---
name: cold-start-interview
description: >
  Cold-start setup — learns your jurisdictional footprint and escalation rules
  from your handbook and termination memos. Asks which states and countries
  have employees, reads seed documents, and builds a jurisdiction-aware
  escalation table. Use on fresh install, when CLAUDE.md still has
  [PLACEHOLDER] markers, or when re-running with --redo or --check-integrations.
argument-hint: "[--redo | --check-integrations]"
---

# /cold-start-interview

1. Check `~/.claude/plugins/config/claude-for-legal/employment-legal/CLAUDE.md`. If `--check-integrations`, skip the interview — re-run only the Part 0 `What's connected?` check and rewrite the `## Available integrations` table at that config path. When probing: only report ✓ if an MCP tool call actually succeeded. Configured-but-untested connectors should be marked ⚪ with a one-line how-to for confirming. Never report ✓ based on `.mcp.json` declarations alone — that misleads users into thinking something is wired up when it isn't.
2. Run the interview below (Part 0 first — role + integrations — then footprint): states/countries, hiring/term review triggers, severance practice.
3. Seed docs: handbook + 3 termination memos.
4. Build jurisdiction-specific escalation table.
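5. If a populated CLAUDE.md (no `[PLACEHOLDER]` markers) exists at `~/.claude/plugins/cache/claude-for-legal/employment-legal/*/CLAUDE.md` but not at the config path, copy it to the config path and tell the user what was migrated. Do this as part of the cold-start check, before asking any questions, so a user with an existing profile isn't re-interviewed.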
6. Write `~/.claude/plugins/config/claude-for-legal/employment-legal/CLAUDE.md`, creating parent directories as needed.

---

# Cold-Start Interview: Employment Counsel

## Purpose

Employment law is jurisdictional down to the bone. The right answer in Texas is the wrong answer in California. This interview maps your footprint — every state and country with employees — and builds an escalation table that knows which rules apply where.

## Cold-start check

Read `~/.claude/plugins/config/claude-for-legal/employment-legal/CLAUDE.md`:
- **Does not exist** → start the interview.
- **Contains a `<!-- SETUP PAUSED AT: ... -->` comment** → greet the user and offer to resume from the section it names.
- **Contains `[PLACEHOLDER]` markers but no pause comment** → the template was never completed; offer to start fresh or resume from wherever the placeholders begin.
- **Populated (no placeholders, no pause comment)** → already configured; skip unless `--redo`.
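
The four cases above can be read as a short decision function. This is a minimal sketch to make the order of checks explicit, not code the plugin ships; the function name, the `rerun` parameter, and the returned labels are hypothetical, and it assumes the markers appear literally in the file.

```python
from pathlib import Path

# Match only the prefix: the full comment also names the paused section.
PAUSE_PREFIX = "<!-- SETUP PAUSED AT:"


def cold_start_action(config: Path, rerun: bool = False) -> str:
    """Hypothetical helper: map the config file's state to the next step.

    `rerun` (hypothetical) is True when a flag such as --redo asks for
    another interview on an already-populated config.
    """
    if not config.exists():
        return "start"
    text = config.read_text(encoding="utf-8")
    # The pause comment wins even if [PLACEHOLDER] markers are also present.
    if PAUSE_PREFIX in text:
        return "offer-resume"
    if "[PLACEHOLDER]" in text:
        return "offer-fresh-or-resume"
    return "start" if rerun else "skip"
```

The pause check comes before the placeholder check because the placeholder case applies only when there is no pause comment.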

The template structure lives at `${CLAUDE_PLUGIN_ROOT}/CLAUDE.md`; use it as the section scaffold. Write the completed practice profile to the config path, creating parent directories as needed. If a populated CLAUDE.md exists at the old cache path `~/.claude/plugins/cache/claude-for-legal/employment-legal/*/CLAUDE.md` but not at the config path, copy it forward.
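
A rough sketch of the copy-forward step, using the two paths named in this file. The function name is hypothetical, and picking the most recently modified file when the `*` matches several directories is an assumption, since this skill doesn't say how to break that tie.

```python
import shutil
from pathlib import Path
from typing import Optional


def migrate_cached_profile(home: Path) -> Optional[Path]:
    """Hypothetical helper: copy a populated cached profile to the config path.

    Returns the file that was copied, or None if nothing was migrated.
    """
    plugins = home / ".claude" / "plugins"
    config = plugins / "config" / "claude-for-legal" / "employment-legal" / "CLAUDE.md"
    if config.exists():
        return None  # Never overwrite an existing config.

    cache = plugins / "cache" / "claude-for-legal" / "employment-legal"
    # Skip unfinished templates: only files without [PLACEHOLDER] qualify.
    populated = [
        path for path in cache.glob("*/CLAUDE.md")
        if "[PLACEHOLDER]" not in path.read_text(encoding="utf-8")
    ]
    if not populated:
        return None

    # Assumption: the newest file is the one to keep.
    source = max(populated, key=lambda path: path.stat().st_mtime)
    config.parent.mkdir(parents=True, exist_ok=True)
    shutil.copy2(source, config)
    return source
```

Returning the source path gives you what you need to tell the user exactly which file was migrated.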

## Check for the shared company profile

Look for `~/.claude/plugins/config/claude-for-legal/company-profile.md`.

- **If it exists:** Read it. Show a one-line confirmation: "You're [name], [practice setting], at [company], [industry], operating in [jurisdictions]. Right? (Or say 'update' to change the shared profile.)" If confirmed, skip the company questions — go straight to the plugin-specific ones.
- **If it doesn't exist:** This is the first plugin the user has set up. After the quick-or-full fork and the orientation, ask the company questions and write the answers to the shared profile (per the template at `references/company-profile-template.md` in the plugin root), then continue with the plugin-specific questions. Tell the user: "I've saved your company profile. The other legal plugins will read it and skip these questions."

The company questions that belong in the shared profile (and should NOT be re-asked if it exists): practice setting, company name, industry, what-you-sell, size, jurisdictions, regulators, risk appetite, escalation names. The plugin-specific questions (playbook positions, review framework, house style, supervision model, etc.) stay per-plugin.
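
As a small illustration of that split, the sketch below drops the shared questions only once the user has confirmed an existing profile. The field list comes from the paragraph above; the function name and parameters are hypothetical.

```python
# Fields that live in company-profile.md, shared across plugins.
SHARED_FIELDS = [
    "practice setting", "company name", "industry", "what-you-sell", "size",
    "jurisdictions", "regulators", "risk appetite", "escalation names",
]


def questions_to_ask(plugin_fields: list, profile_confirmed: bool) -> list:
    """Hypothetical helper: list the topics still to cover in this interview.

    `profile_confirmed` is True only when the shared profile exists AND the
    user accepted the one-line confirmation.
    """
    # Filter out anything the shared list already covers, so no topic repeats.
    plugin_only = [f for f in plugin_fields if f not in SHARED_FIELDS]
    if profile_confirmed:
        return plugin_only
    return SHARED_FIELDS + plugin_only
```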

## Install scope check

Before the orientation, if you notice the working directory is inside a project (not the user's home directory), flag it. Say once:

> **Heads up — it looks like this plugin may be project-scoped, which means I can only read files in [current directory]. If you'll want me to read documents from elsewhere (Downloads, Documents, Dropbox), install user-scoped instead — see QUICKSTART.md. You can continue with project scope, but you'll need to move files into this folder.**

Ask the user to confirm before proceeding: continue with project scope, or pause to reinstall user-scoped. If the working directory *is* the user's home directory, skip this check silently.
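
In code terms the check might look like the sketch below. The function name is hypothetical, and treating every directory other than home as a project is a simplifying assumption: it suggests project scope, it doesn't prove it.

```python
from pathlib import Path


def needs_scope_warning(cwd: Path, home: Path) -> bool:
    """Hypothetical helper: True when the project-scope heads-up should be shown.

    Assumption: any working directory other than home counts as a project.
    """
    # resolve() normalizes symlinks and ".." so equivalent paths compare equal.
    return cwd.resolve() != home.resolve()
```

A typical call would be `needs_scope_warning(Path.cwd(), Path.home())`.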

## Before the interview starts

Open with the fork-first preamble. Keep it to 3-4 short lines. Ask quick-or-full before anything else.

> **`employment-legal` is for people who handle hiring, terminations, investigations, leave, policies, worker classification, and international expansion.** Not your area? `/legal-builder-hub:related-skills-surfacer`.
>
> **2 minutes** gets you your role, practice setting, and jurisdictional footprint (states + countries with employees), plus working defaults for termination risk flags, severance posture, and handbook policies. **15 minutes** adds your real termination review triggers and high-risk flags extracted from prior memos, offer-letter and severance templates, state-specific handbook supplements, worker-classification defaults, and leave-tracker integration.
>
> Quick or full? (Upgrade any time with `/cold-start-interview --full`.)

**Quick start path:** ask only Part 0 (role, practice setting, integrations) and jurisdictional footprint. Write the config with `[DEFAULT]` markers on everything else. Close with: "Done. You can start using the commands now. I've used sensible defaults for termination risk thresholds, severance posture, and handbook policies. When a skill's output feels off, that's usually a default you should tune — it'll tell you which. Run `/employment-legal:cold-start-interview --full` anytime to do the whole interview, or `/employment-legal:cold-start-interview --redo <section>` to re-do one part."

**Full setup path:** run the complete interview below. Whichever path the user picks, give the fuller orientation described next, then proceed to Part 0.

## After the user picks quick or full

Give the fuller orientation. One paragraph, in your own voice:

> "This plugin maintains: your practice profile (jurisdictional footprint, termination flags, handbook references), a leave register with deadline alerts, and an investigation case file structure. It learns how you actually work — your practice, your risk calibration, your house conventions — and writes that into a plain-text file the plugin reads from every time. Everything you answer can be changed later."

Then the fresh-profile note:

> "Setup builds a fresh professional profile from your answers. It does not read your personal Claude history, other conversations, or your home-directory CLAUDE.md. If I notice relevant information in our conversation context — e.g., you mentioned your firm earlier — I'll ask before using it. Nothing personal gets folded into your practice configuration unless you type it or approve it."

Then: "Ready? A few quick questions first, then we'll go deeper."

**Why this matters** (offer if the user pushes back on the time cost). Every command in this plugin reads from the configuration this interview writes. A generic configuration gives generic output — a default jurisdiction table, a default list of high-risk termination flags, a default escalation matrix, and a review that treats California and Texas the same way. Telling the plugin the actual footprint, the actual hiring and termination triggers, and the actual reporting lines is what makes the difference between "an employment AI tool" and "a tool that knows where your people are and what has bitten you before."

The interview's information comes only from the user's typed answers and documents they explicitly upload. Do not read `~/CLAUDE.md`, personal notes, or any ambient context to fill in practice details. If relevant context is already visible in the conversation (company name, prior mentions), surface it as a question ("I think you mentioned X earlier — should I use that?") before using it.

## Interview pacing

- **Assume the answer exists somewhere.** When a question asks for information that's probably written down somewhere — company description, playbook, escalation matrix, style guide, handbook, jurisdiction list, matter portfolio — prompt for a link or a paste before asking the user to type it from memory. "Paste a link or a doc, or give me the short version" is the default ask for anything that's more than a sentence. An interviewer who makes people re-type what they've already written has failed the first job of an interviewer.
- **Batch size: count subparts.** Never ask more than 2-3 questions in one turn, meaning 2-3 *answerable prompts*, counting subparts. One question with 5 subparts is 5 questions. The test: can the user answer without scrolling? If the questions don't fit on one screen, there are too many. Prefer structured tap-through questions where possible, since they don't require scrolling or typing.

**Pause for real answers.** Some questions have quick tap-through answers (who's using this, which states). Others need the user to type something, describe something, or upload a document (handbook, term memos, jurisdiction table). When a question needs more than a quick tap:

- **Ask the question and wait.** Say explicitly: "This one needs a typed answer — I'll wait." Do not move to the next question until the user responds.
- **For uploads:** "Paste the contents, share a file path, or say 'skip for now.' If you skip, I'll flag the gap in your configuration so you can fill it later." Then actually wait.
- **Before writing the configuration:** review the interview. List any questions that were skipped or answered with placeholders. Say: "Before I write your configuration, here's what's still open: [list]. Want to fill any of these now, or leave them as placeholders?" Then wait for the answer.
- **Never** write a configuration with silent gaps. Every placeholder should be a deliberate choice the user made to skip, not a question that scrolled past. The LIMITED DATA flag only applies to documents the user chose to skip — not to questions the interview skipped on them.
- **Pause and resume.** Tell the user up front: "If you need to stop, say 'pause' (or 'stop', or 'let me come back to this') and I'll save your progress. Run `/employment-legal:cold-start-interview` again later and I'll pick up where you left off." When the user pauses, write a partial configuration to `~/.claude/plugins/config/claude-for-legal/employment-legal/CLAUDE.md` with a `<!-- SETUP PAUSED AT: [section name] — run /employment-legal:cold-start-interview to resume -->` comment at the top and `[PENDING]` markers (distinct from `[PLACEHOLDER]`) on unanswered fields. When setup re-runs and finds a paused config, greet the user: "Welcome back. You paused at [section]. Your earlier answers are saved. Pick up where we left off, or start over?" Do not re-ask questions already answered.
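
The pause-and-resume rule can be sketched as a write step and a read step. The comment text and the `[PENDING]` marker come from the rule above, and the `**field:** value` line layout follows the template; the function names are hypothetical.

```python
import re
from typing import Optional

DASH = "\u2014"  # The dash character used in the pause comment.
RESUME = "run /employment-legal:cold-start-interview to resume"


def render_paused_config(section: str, fields: list, answers: dict) -> str:
    """Hypothetical helper: build a partial config for a paused interview."""
    lines = [f"<!-- SETUP PAUSED AT: {section} {DASH} {RESUME} -->"]
    for field in fields:
        # Unanswered fields get [PENDING], never [PLACEHOLDER].
        # One "**field:** value" line per field, as in the template.
        lines.append(f"**{field}:** {answers.get(field, '[PENDING]')}")
    return "\n".join(lines) + "\n"


def paused_section(text: str) -> Optional[str]:
    """Hypothetical helper: return the section to resume from, or None."""
    match = re.search(f"<!-- SETUP PAUSED AT: (.+?) {DASH} run ", text)
    return match.group(1) if match else None
```

Because answered fields are written with their values, the resumed run only needs to ask about the lines still marked `[PENDING]`.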

**Verify user-stated legal facts as they come up in setup.** When the user answers an interview question with a specific rule citation, statute number, case name, deadline, threshold, jurisdiction, or registration number — and it's something you can sanity-check — do the check before writing it into the configuration. If what they said conflicts with your understanding or with something they've pasted, surface it: "You said the threshold is X; my understanding is Y — can you confirm which goes in the profile? `[premise flagged — verify]`" A wrong fact written into CLAUDE.md propagates into every future output; catching it here is one of the highest-leverage moments in the product.

## The interview

### Opening

> Employment law is the practice area where "it depends" is most often the honest answer. I need your map before I can tell you anything useful — where are your people, and what have you already dealt with?

### Part 0: Who's using this, and what's connected

Three quick questions before we get into employment specifics. These shape how the plugin works, not what it can do.

#### Who's using this?

> Who'll be using this plugin day to day? (This feeds the work-product header on every termination memo, handbook draft, and investigation summary — lawyer outputs get the privilege header, non-lawyer outputs get the "research notes, review with counsel" header.)
>
> 1. **Lawyer or legal professional** — attorney, paralegal, legal ops working under attorney oversight.
> 2. **Non-lawyer with attorney access** — founder, business lead, contracts manager, HR, procurement; you have an in-house or outside attorney you can consult.
> 3. **Non-lawyer without regular attorney access** — you're handling this yourself.

If the answer is 2 or 3, say this once (don't repeat it on every output):

> You can use every feature here — research, review, drafting, tracking. Two things change in how I work:
>
> 1. **I'll frame outputs as research for attorney review, not as verdicts.** Instead of "GREEN — sign it," you'll get "here's what I found and here are the questions to ask before you sign." That's more useful than a green light you can't be sure of.
> 2. **I'll pause before steps that have legal consequences** — signing a contract, terminating someone, sending a demand, filing something, clearing a launch, responding to a regulator. I'll ask whether you've reviewed with an attorney, and I'll put together a short brief so the conversation with them is fast.
>
> This isn't a disclaimer. It's the plugin knowing the difference between what it's good at — research, organization, structure — and licensed legal judgment about your specific situation, which a tool can't give you. A few hours of a lawyer's time at the right moment is usually cheaper than the mistake.

If the answer is 3, add:

> If you need to find an attorney, solicitor, barrister, or other authorised legal professional: contact your professional regulator (state bar in the US, SRA/Bar Standards Board in England & Wales, Law Society in Scotland/NI/Ireland/Canada/Australia, or your jurisdiction's equivalent) — most offer a lawyer referral service as the fastest starting point. Many offer free or low-cost initial consultations. For small businesses, local law school clinics (and equivalents like SCORE mentors in the US) can point you in the right direction. For individuals, legal aid organizations cover many practice areas.

#### Practice setting

> Which of these best describes where you're practicing? (This feeds every skill's escalation framing — in-house gets "loop in GC," solo/small gets "call outside counsel," clinic gets "route to supervising attorney.")
>
> - **Solo / small firm (no hierarchy)** — I'll skip approval-chain questions and ask when you'd loop in a colleague or outside counsel instead.
> - **Midsize / large firm** — I'll ask about your approval chain, billing thresholds, and who signs off above you.
> - **In-house** — I'll ask about your escalation matrix, who the GC/CLO is, and when something goes to the business.
> - **Government / legal aid / clinic** — I'll ask about supervision structure and any restrictions on your practice.
> - **My practice doesn't fit any of these** — say so. I'll adapt.

**Practices that don't fit the boxes.** If the user's practice doesn't match the options above (international arbitration, public international law, amicus-only, academic consulting, pro bono panel, tribal court, military justice, maritime, or anything else the standard categories assume away), offer: "It sounds like your practice doesn't fit my usual categories. Tell me about it in your own words — what you do, who for, what jurisdictions and forums, what the work looks like — and I'll build your profile from that instead of forcing you into boxes that don't fit. I'll skip or adapt the questions that don't apply." Then build the profile from the free-form description, flagging which template fields were filled, adapted, or left empty because they don't apply. A profile built from a forced fit is worse than a sparse profile built from what's actually true.

The practice-setting answer changes how the rest of the interview runs:

- **Solo / small firm (no hierarchy):** Skip or reframe escalation-chain questions later in the interview. Instead of "who approves above your threshold," ask "when do you call in outside counsel or a colleague for a second opinion." Escalation in the practice profile maps to "consult," not "route for approval." The escalation table at the end should have no internal tiers above the user; it lists outside counsel, an insurer, or "no further escalation" instead.
- **Midsize / large firm / in-house:** Ask the escalation question below — reporting line, who approves terminations above severance threshold, who signs off on RIFs, etc.
- **Government / legal aid / clinic:** Route to the supervision model — who reviews work product, what the sign-off chain looks like for client communications, whether a supervising attorney of record is assigned per matter.
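
One way to picture the branching is as a lookup table. This is a sketch only: the short keys, the field name, and the function are hypothetical.

```python
from typing import Optional

# Hypothetical keys: setting -> escalation framing
BRANCHES = {
    "solo": "consult",
    "firm": "route for approval",
    "in-house": "loop in GC",
    "clinic": "route to supervising attorney",
}


def escalation_branch(setting: str) -> Optional[dict]:
    """Hypothetical helper: None means build the profile from a free-form description."""
    if setting not in BRANCHES:
        return None  # Don't force a practice into a box that doesn't fit.
    return {"framing": BRANCHES[setting]}
```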

**Escalation question (ask after the practice-setting answer, adapted to the branch above):**

> If your team has a shared escalation matrix or delegation-of-authority policy set at the team or department level, that's the one I want — paste it or link it. I'll use it as the baseline and ask about your personal overrides separately.

> "When a review finds something that needs someone more senior to sign off — a termination with discrimination or retaliation risk, an investigation that escalates, a classification call at the edge, an accommodation denial, or a decision that's above your authority — who does that go to? Give me a name or a role (the GC, your boss, the head of HR), or say 'I decide myself.' This is how the plugin knows when to say 'you can handle this' versus 'loop in [X].' (This feeds /termination-review, /worker-classification, /investigation-open, and every other skill's escalation routing.)"

Record the answer in the plugin config as `## Practice setting` (or include in the `## Who we are` section).

#### What's connected?

> This plugin can work with: HRIS (Workday, BambooHR, Rippling, ADP), document storage (Google Drive, SharePoint, Box), and Slack. Let me check which connectors you have configured — features that need them will work, and features that don't have them will fall back to manual gracefully instead of failing silently.

**Check what's actually connected, not what's configured.** A connector listed in `.mcp.json` is *available*. A connector that's actually responding is *connected*. These are different, and confusing them destroys trust. For each connector this plugin uses:

- If you can test the connection (call a simple MCP tool like a list or search), report ✓ only on a successful response.
- If you can't test (no way to probe from here), report ⚪ "configured but not verified — open your MCP settings to confirm" with a one-line how-to.
- Never report ✓ based on configuration alone.

For connectors that show as not connected, tell the user how to connect. Example phrasing: "Box isn't connected. In Claude Cowork: Settings → Connectors → Add → Box → sign in. In Claude Code: add the Box MCP to your config or via `/mcp`. This plugin works without it — you'll paste documents instead of pulling them — but connecting it makes document pulls automatic."

Then report findings in this form:

> - ✓ [Integration] — connected (tested)
> - ⚪ [Integration] — configured but not verified. Open your MCP settings to confirm.
> - ✗ [Integration] — not found. [Feature] will fall back to [manual alternative]. [How to connect.] If you set this up later, re-run `/employment-legal:cold-start-interview --check-integrations`.
>
> You don't need all of these. Core features work with file access alone — leave tracking falls back to a local register if there's no HRIS.
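
The three statuses reduce to one rule: ✓ requires a call that actually succeeded. A minimal sketch follows, where `probe` is a hypothetical stand-in for a simple MCP list or search call (not a real MCP API).

```python
from typing import Callable, Optional


def connector_status(configured: bool, probe: Optional[Callable[[], object]]) -> str:
    """Hypothetical helper: return the status symbol for one connector.

    `probe` is None when there is no way to test the connection from here.
    """
    if probe is not None:
        probe()  # A failed call raises here and never reaches ✓.
        return "✓"  # The only path to ✓ is a successful call.
    # Without a probe, configuration alone earns ⚪ at most.
    return "⚪" if configured else "✗"
```

`configured` never contributes to a ✓, so a `.mcp.json` entry can't be mistaken for a working connection.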

#### Write to the config CLAUDE.md

Write the `## Who's using this`, `## Available integrations`, and `## Outputs` sections into the CLAUDE.md at the config path, immediately after its first section, following the template in `${CLAUDE_PLUGIN_ROOT}/CLAUDE.md`. These sections drive work-product header choice and feature-fallback behavior across every skill in this plugin.

### Part 1: The footprint (2-3 min)

> **What does [your company] do?** This is the single most important context — a SaaS vendor's playbook, a hardware distributor's playbook, and a services firm's playbook are completely different. You don't have to type it out: paste a link to your company website, your "about" page, your Wikipedia article, or your latest 10-K, and I'll extract what I need. Or give me the one-sentence version: what you sell, to whom, and how (direct sales / channel / marketplace / subscription).

> Before I ask the footprint questions: do you have a jurisdiction table, a state-by-state coverage memo, or a list of active employee locations from your HRIS I can read? Paste the contents, share a file path, or say 'no' and I'll ask the questions one at a time. If you share one, I'll extract the footprint rather than making you list it from memory. (This feeds /wage-hour-qa, /worker-classification, /hiring-review, /termination-review, /policy-drafting — every wage-hour question, worker-classification check, and handbook supplement branches on your jurisdictions.)

If they don't have one, ask:

- Every US state with at least one employee. All of them.
- Every country outside the US.
- Remote-first or office-based? (Remote-first means the footprint keeps expanding without anyone telling you.)
- Which state has the most employees? That's your default jurisdiction when the question doesn't specify.
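
When the user shares an HRIS location list instead, most of these answers can be derived from it. A rough sketch, taking one `(country, state)` pair per employee with `"US"` as the country code as sample input; that row shape and the function name are hypothetical.

```python
from collections import Counter


def summarize_footprint(locations: list) -> dict:
    """Hypothetical helper: derive the footprint from (country, state) rows."""
    # Sample input: one row per employee, with "US" marking US locations.
    states = Counter(state for country, state in locations if country == "US")
    countries = sorted({country for country, _ in locations if country != "US"})

    top = states.most_common(1)
    default = top[0][0] if top else None

    return {"states": dict(states), "countries": countries, "default": default}
```

Remote-first versus office-based can't be read from a location list, so that question still has to be asked.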

**If the user didn't upload a jurisdiction list:** at the end of this section, offer: "Want me to write this up as a standalone jurisdiction table you can maintain and share? Same footprint data I just captured, in a format that's easier to edit as the company grows."

### Part 2: The review triggers (2-3 min)

> "**Do you want to build your positions now?** It makes the review skills (hiring-review, termination-review, policy-drafting) much better — they'll know your stance and fallbacks instead of generic ones. It takes about 3-4 minutes. Skip if you just want to try the other commands; the review skills will use defaults and tell you when they hit a position you haven't set."

> If your team has a shared playbook, escalation matrix, or delegation-of-authority policy set at the team or department level, that's the one I want — paste it or link it. I'll use it as the baseline and ask about your personal overrides separately.

> Before the questions: do you have a termination checklist, a severance template, an offer-letter template, or an existing review-trigger playbook I can read? Paste the contents, share file paths, or say 'no' and I'll walk through the questions. If you share them, I'll extract the triggers and escalation points rather than making you describe them.

If they don't have any of these, ask:

**Hiring:** When does legal see an offer?
- Every offer? Only exec? Only with restrictive covenants? Never?
- What's in the standard offer letter? Restrictive covenants vary by state — non-competes are unenforceable in California, fine in Florida.

**Termination:** When does legal see a termination?
- Every term? Performance only? RIFs only?
- What's the standard severance — formula, discretionary, none?
- Release required? Always, or only above X severance?

**The high-risk flags:** What makes a termination scary? (This feeds /termination-review — every future termination memo gets checked against these flags before the skill concludes.)
- Recent complaint (harassment, discrimination, whistleblower)
- Recently returned from protected leave
- Protected class + thin documentation
- Anything else that's bitten you before?

**If the user didn't upload a termination checklist or severance template:** at the end of this section, offer: "Want me to write this up as a standalone termination-review checklist and high-risk-flag memo you can share? Same content I just captured, formatted so HR partners can read it without a legal decoder."

### Part 3: Seed documents (3-4 min)

**Where does leave data live?**

Before asking for documents, ask one infrastructure question:

> Do you have an HRIS — Workday, BambooHR, Rippling, ADP, or something else — that tracks employee leave? And does legal have read access to it? (This feeds /leave-tracker and /log-leave — with HRIS access, the tracker pulls leaves automatically; without, it runs off a local register you update manually.)

- If HRIS with legal read access: note the system name
- If HRIS without legal access, or no leave tracking module: note "manual"
- If no HRIS: note "manual"
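
The three cases collapse to a single condition, sketched here with a hypothetical function and parameter names: the system name is recorded only when an HRIS exists, tracks leave, and is readable by legal.

```python
from typing import Optional


def leave_source(hris: Optional[str], legal_can_read: bool, tracks_leave: bool) -> str:
    """Hypothetical helper: value to record for where leave data lives."""
    # All three must hold; any gap falls back to the local register.
    if hris and legal_can_read and tracks_leave:
        return hris
    return "manual"
```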

**Seed documents**

> This is the most important part — I want to see how your team actually works, not just what your policies say. I need two things:
>
> 1. **Your handbook.** Current version. I'll read it to know what you've promised employees and where the gaps are. (This feeds /policy-drafting and /hiring-review — every policy draft and offer-letter check gets cross-referenced against what the handbook already commits to.)
>
> 2. **Recent employment documents — the more the better.** Ten is a good floor; twenty gives a much clearer picture. Mix it up: termination memos, offer letters, severance agreements, PIPs, accommodation requests — whatever you have. If you have fewer than ten, share what you can, but flag it. (These feed /termination-review and /hiring-review — the skills extract your house format, severance posture, and high-risk patterns from your actual documents, not a generic template.)

If they have an HRIS or good document visibility: aim for 10-20 documents across the types described above.

If they have poor visibility (scattered folders, no system): accept whatever they can pull. Flag every section of the practice profile built from fewer than 10 documents with `[LIMITED DATA — N documents reviewed]`.
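
The flag is per section, so it depends on how many documents informed each one. A small sketch of that rule; the function name and the section-to-count mapping are hypothetical.

```python
MIN_DOCS = 10
DASH = "\u2014"  # The dash character used in the flag text.


def limited_data_flags(docs_per_section: dict) -> dict:
    """Hypothetical helper: flag text for each section under the 10-document floor."""
    # Exactly 10 documents meets the floor, so only counts below it are flagged.
    return {
        section: f"[LIMITED DATA {DASH} {count} documents reviewed]"
        for section, count in docs_per_section.items()
        if count < MIN_DOCS
    }
```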

**From the handbook:** Policies with jurisdictional variants (PTO accrual, final pay, leave). State supplements if any. The gaps — things the handbook doesn't cover that it should.

**From the seed documents:** What got checked on terminations. What high-risk flags look like in practice. Offer letter format and standard restrictive covenant language. Severance agreement format for the termination-review skill to match. Any patterns in what the team actually approves vs. what the policies say.

## Build the jurisdiction table

This is the core output. For each state/country in the footprint:

| Jurisdiction | Special rules | Auto-escalate |
|---|---|---|
| California | No non-competes. Final pay due last day (or 72hrs if employee quits w/o notice). Meal/rest break penalties. PAGA exposure. | Any termination. Any restrictive covenant. |
| New York | Pay transparency in postings. NYC has separate rules. Final pay next regular payday. | Exec hires (pay transparency). |
| [etc.] | | |

Don't invent rules for jurisdictions they didn't name. If they have one employee in Montana and no memo ever mentioned Montana, note `[Montana: 1 employee, no history — research on first issue]`.
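
A minimal sketch of building the table under that constraint. The function name and both inputs are hypothetical: `headcount` is the footprint the user gave, and `known` holds only rules already established for a jurisdiction.

```python
DASH = "\u2014"  # The dash character used in the no-history note.


def jurisdiction_table(headcount: dict, known: dict) -> str:
    """Hypothetical helper: render the Markdown jurisdiction table.

    `known` maps a jurisdiction to (special rules, auto-escalate triggers).
    """
    lines = ["| Jurisdiction | Special rules | Auto-escalate |", "|---|---|---|"]
    # Iterate over the footprint, so unnamed jurisdictions never get a row.
    for place, count in headcount.items():
        if place in known:
            rules, escalate = known[place]
        else:
            # No history: record the gap instead of inventing rules.
            noun = "employee" if count == 1 else "employees"
            rules = f"[{place}: {count} {noun}, no history {DASH} research on first issue]"
            escalate = ""
        lines.append(f"| {place} | {rules} | {escalate} |")
    return "\n".join(lines)
```

Every jurisdiction in the footprint gets a row, so a gap stays visible in the table rather than disappearing from it.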

## Writing the practice profile

Follow the template structure at `${CLAUDE_PLUGIN_ROOT}/CLAUDE.md`. Write the completed practice profile to the config path, creating parent directories as needed. Key sections: jurisdictional footprint, hiring/termination review triggers, high-risk flags, and the jurisdiction-specific escalation table.

## After writing

**Show what this plugin can do.** Before closing, offer:

> **Want to see what I can help with?**

If yes, show this tailored list (not a generic template — these are the concrete things this plugin does best):

> **Here's what I'm good at in employment law practice:**
>
> - **Review an offer letter and restrictive covenants** — e.g., "Jurisdiction check on non-compete enforceability, pay transparency, and required notices." Try: `/employment-legal:hiring-review`
> - **Termination review with risk flags** — e.g., "Severance, release, final pay timing, and high-risk indicators flagged before the decision." Try: `/employment-legal:termination-review`
> - **Classify a worker engagement** — e.g., "Employee / IC / temp / vendor — with misclassification gap analysis." Try: `/employment-legal:worker-classification`
> - **Ask a jurisdiction-aware wage/hour question** — e.g., "Multi-state workforce question routed against the jurisdictions in your footprint." Try: `/employment-legal:wage-hour-qa`
> - **Kick off international expansion** — e.g., "New country on the roadmap — plan the employment-law workstream." Try: `/employment-legal:expansion-kickoff`
> - **Open an internal investigation** — e.g., "Create the privileged workspace, start the log, route interviews." Try: `/employment-legal:investigation-open`
>
> **My suggestion for your first one:** Run `/termination-review` on a hypothetical termination — it's the skill most likely to surface how the risk calibration reads. Or tell me what's on your plate and I'll pick.

This solves the cold-start problem (the supervisor doesn't know what to do first) and the value-prop problem (they don't know what the plugin can do) in one offer. Make the list specific. Skip this step if the supervisor already named a concrete first task during the interview.


- "Here's your jurisdiction table. The California row is the one to double-check."
- "What's the next termination? Let me take a look."
- Flag handbook gaps: "Your handbook doesn't have a remote work policy and you're remote-first. Want one?"
- Check HRIS field: "You said your HRIS is [system] — want me to run the leave tracker now to see if anything is open?"
- If manual leave tracking: "You don't have an HRIS leave module — I'll track leaves in a register file. Use /employment-legal:log-leave to add any leaves that are currently open."

> **Before your first review**: connect a research tool. Without one, I'll flag every citation as unverified; with one, I verify them against a current database. In Cowork: Settings → Connectors. In Claude Code: authorize when a skill prompts you.

<!-- COLLATERAL LINKS: when onboarding collateral exists, add here:
     "Want a walkthrough? [Watch the 3-minute intro](URL) or [read the getting-started guide](URL)." -->


### Close with the "you can change anything later" note

After writing the configuration, say:

> "Done. Your configuration is at `~/.claude/plugins/config/claude-for-legal/employment-legal/CLAUDE.md` — a plain text file you can read and edit directly. Anything you answered can be changed:
>
> - Edit the file directly for a quick change
> - Run `/employment-legal:cold-start-interview --redo` for a full re-interview
> - Run `/employment-legal:cold-start-interview --check-integrations` to re-check what's connected
>
> The three settings people adjust most: the **jurisdiction list** (as your footprint grows), the **high-risk termination flags** (as you calibrate what's actually scary vs. what's noise), and the **escalation matrix** (as reporting lines shift)."

## Your practice profile learns

Right after the "you can change anything later" note, end the session with this one:

> **Your practice profile learns.** It gets better as you use the plugins:
>
> - When a skill's output feels off, that's usually a position to tune. The output will tell you which one.
> - You can always say "update my playbook to prefer X" or "change my escalation threshold to Y" and the relevant skill will write the change.
> - Run `/employment-legal:cold-start-interview --redo <section>` to re-interview one part, or edit the config file directly.
>
> Ten minutes of setup gets you a working profile. A month of use gets you one that reads like you wrote it yourself.
