---
name: customize
description: >
  Guided customization of your employment practice profile — change one thing
  without re-running the whole cold-start interview. Adjust jurisdictional
  footprint, risk posture, escalation contacts, hiring review rules,
  termination review rules, handbook positions, investigation preferences,
  or matter workspace paths. Use when the user says "change my [thing]",
  "add a jurisdiction", "update my profile", "edit my config", or "customize".
argument-hint: "[section name, or describe what you want to change]"
---

# /customize

## When this runs

The user typed `/employment-legal:customize`. They want to change something
in their practice profile — a jurisdiction, a risk posture, an escalation
contact, a handbook position — without re-running the whole cold-start
interview and without hand-editing YAML.

## What to do

1. **Read the config.** Read
   `~/.claude/plugins/config/claude-for-legal/employment-legal/CLAUDE.md`
   (and `~/.claude/plugins/config/claude-for-legal/company-profile.md` one
   level up). If the plugin config does not exist or still contains
   `[PLACEHOLDER]` values, say:

   > You haven't run setup yet. Run `/employment-legal:cold-start-interview`
   > first — customize is for adjusting a profile you already have.

2. **Show the customizable map.** List what's in the profile, grouped, with a
   one-line summary of the current value:

   - **Company / who you are** — name, industry, practice setting, jurisdictions
     *(shared across all 12 plugins — changes flow through
     `company-profile.md`)*
   - **Jurisdictional footprint** — states (and countries) where employees
     work, single-state vs. multi-state, and any upcoming expansion. This
     drives state-specific supplement logic.
   - **Risk posture** — conservative / middle / aggressive, what each means
     for flagging termination risk, restrictive covenant enforceability, and
     leave accommodation
   - **People** — HR partners, people team lead, outside counsel, escalation
     chain, investigation sponsor
   - **Hiring review** — offer letter template, restrictive covenants
     posture, background check vendor, standard at-will language
   - **Termination review** — severance framework, release language, final
     pay timing rules per state, high-risk flags
   - **Handbook** — handbook file path, state supplements approach, review
     cadence
   - **Investigation preferences** — privileged labeling, interview protocol,
     audience-specific summary templates
   - **Workflow** — matter workspaces, leave tracker cadence, expansion
     project paths
   - **Integrations** — HRIS / Slack / document storage status, fallbacks

3. **Ask what they want to change.**

   > What would you like to adjust? Pick a section, or describe the change in
   > your own words.

4. **Make the change.** Show the current value, ask for the new value, explain
   what changes downstream, get the user's confirmation, and then write the
   new value to the config.

   Examples:
   - *Adding Washington to the jurisdictional footprint:* "`/wage-hour-qa`
     and `/termination-review` will start applying WA rules. `/handbook-
     updates` will prompt for a WA supplement. `/hiring-review` will now
     flag non-compete attempts in WA (unenforceable)."
   - *Severance framework 2 weeks → 4 weeks per year of service:*
     "`/termination-review` will use the new baseline in severance
     calculations."
   - *Risk posture middle → conservative:* "I'll flag more terminations for
     escalation, recommend more protective release language, and be stricter
     on restrictive covenants."

5. **For shared-profile changes** (company name, industry, jurisdictions,
   practice setting, stage): write to
   `~/.claude/plugins/config/claude-for-legal/company-profile.md` and note:

   > This change affects all 12 plugins — any plugin that reads your
   > jurisdiction footprint now sees [new value].

6. **Close.**

   > Done. Your next output will reflect the change. Anything else? You can
   > run `/employment-legal:customize` anytime.
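
The two file-level decisions in this procedure (the setup check in step 1 and
the shared-vs-plugin write in step 5) can be sketched as follows. This is a
minimal sketch of the logic, not code the plugin ships. The file paths come
from the steps above; the function names and field keys are hypothetical, and
the check matches unfilled values written as `[PLACEHOLDER]` or
`[PLACEHOLDER — hint]`.

```python
from pathlib import Path

# Hypothetical keys for the shared-profile fields listed in step 5.
SHARED_FIELDS = {
    "company_name",
    "industry",
    "jurisdictions",
    "practice_setting",
    "stage",
}


def plugin_config(root: Path) -> Path:
    """Return the employment-legal config path under the config root."""
    return root / "employment-legal" / "CLAUDE.md"


def is_set_up(root: Path) -> bool:
    """Step 1: True only if the plugin config exists and is fully filled in."""
    config = plugin_config(root)
    if not config.is_file():
        return False
    # Matches both [PLACEHOLDER] and [PLACEHOLDER — hint].
    return "[PLACEHOLDER" not in config.read_text(encoding="utf-8")


def write_target(root: Path, field: str) -> Path:
    """Step 5: shared fields go to company-profile.md, the rest stay local."""
    if field in SHARED_FIELDS:
        return root / "company-profile.md"
    return plugin_config(root)
```

Here `root` would be
`Path("~/.claude/plugins/config/claude-for-legal").expanduser()`. When
`is_set_up` returns `False`, show the setup message and stop; when
`write_target` returns `company-profile.md`, include the "affects all 12
plugins" note.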

## Guardrails

- **Never delete a section.** If the user wants to "remove" a jurisdiction,
  offer to mark it `[Not currently staffed — retain rules for re-entry]` and
  explain that going to `[Not configured]` will drop state-specific
  flagging.
- **Flag internal inconsistency.** If the change would make the profile
  inconsistent (e.g., CA in the footprint plus an aggressive non-compete
  posture, or an aggressive risk posture plus "every termination goes to
  outside counsel"), name the conflicting settings before writing the change.
- **Flag guardrail degradation.** The pre-flight citation check, source
  attribution tags, and `[verify]` tags on cited statutes are load-bearing;
  do not remove them. The `[review]` flag is also load-bearing; explain the
  trade-off before adjusting it.
- **One change at a time.** Don't re-ask the whole interview.
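
The "never delete" and "flag internal inconsistency" guardrails can be
sketched as below. This is an illustration under stated assumptions, not the
plugin's implementation: the status markers and the two example conflicts come
from the list above, while the `Profile` shape, its field names, and the
function names are hypothetical. It also assumes a jurisdiction marked "not
currently staffed" still counts as in the footprint, since its rules are
retained.

```python
from dataclasses import dataclass, replace

# Status markers from the guardrails (\u2014 is the dash in the marker text).
NOT_STAFFED = "[Not currently staffed \u2014 retain rules for re-entry]"
NOT_CONFIGURED = "[Not configured]"


@dataclass(frozen=True)
class Profile:
    """Hypothetical in-memory view of the settings these checks need."""

    footprint: dict[str, str]  # jurisdiction code -> status
    risk_posture: str  # conservative / middle / aggressive
    non_compete_posture: str
    all_terminations_to_outside_counsel: bool


def retire_jurisdiction(profile: Profile, code: str) -> Profile:
    """Mark a jurisdiction as unstaffed instead of deleting its entry."""
    if code not in profile.footprint:
        raise KeyError(code)
    return replace(profile, footprint={**profile.footprint, code: NOT_STAFFED})


def find_tensions(profile: Profile) -> list[str]:
    """Return conflicts to raise with the user; does not block the change."""
    tensions = []
    # Assumption: any status other than NOT_CONFIGURED keeps the rules active.
    ca_in_footprint = profile.footprint.get("CA", NOT_CONFIGURED) != NOT_CONFIGURED
    if ca_in_footprint and profile.non_compete_posture == "aggressive":
        tensions.append("CA footprint vs. aggressive non-compete posture")
    if (
        profile.risk_posture == "aggressive"
        and profile.all_terminations_to_outside_counsel
    ):
        tensions.append("aggressive risk posture vs. outside counsel on every termination")
    return tensions
```

Building the proposed profile as a copy lets the conflict check run on the new
values before anything is written to the config.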
