---
name: expansion-kickoff
description: >
  Kick off international expansion planning for a new country: gathers intake,
  runs EOR vs. entity framing, drafts cross-functional questions, surfaces
  country-specific flags, and creates a persistent tracker. Use when someone
  says "we're hiring in [country]", "expansion to [country]", or "first hire
  in [country]".
argument-hint: "[country name]"
---

# /expansion-kickoff

Starts an international expansion project for a new country. The skill gathers
intake, frames the employer of record (EOR) vs. entity decision, drafts
cross-functional questions, surfaces country-specific flags, and creates a
persistent tracker.

## Instructions

1. Load `~/.claude/plugins/config/claude-for-legal/employment-legal/CLAUDE.md` for the jurisdictional footprint and escalation table.
2. Load the `international-expansion` reference skill and run the full workflow.
3. Once the country is known, check for an existing tracker file (`~/.claude/plugins/config/claude-for-legal/employment-legal/expansion-[slug].yaml`).
   If one exists, flag it before overwriting anything: "An expansion tracker for [country] already exists. Use
   `/employment-legal:expansion-update [country]` to update it, or confirm
   you want to start over."
4. Create `~/.claude/plugins/config/claude-for-legal/employment-legal/expansion-[slug].yaml` on completion.
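
The existing-tracker check above can be sketched in Python. This is a minimal
sketch, not the skill's implementation: the directory, filename pattern, and
notice text come from the instructions, while the helper names
(`tracker_path`, `existing_tracker_notice`) are hypothetical.
This file does not define `[slug]`, so the sketch takes it as an argument.

```python
from pathlib import Path
from typing import Optional

# Config directory named in the instructions.
CONFIG_DIR = Path.home() / ".claude/plugins/config/claude-for-legal/employment-legal"


def tracker_path(slug: str, base: Path = CONFIG_DIR) -> Path:
    """Hypothetical helper. Build the expansion-[slug].yaml path."""
    return base / f"expansion-{slug}.yaml"


def existing_tracker_notice(country: str, slug: str, base: Path = CONFIG_DIR) -> Optional[str]:
    """Hypothetical helper. Return the warning text, or None if no tracker exists."""
    if not tracker_path(slug, base).exists():
        return None
    return (
        f"An expansion tracker for {country} already exists. Use "
        f"`/employment-legal:expansion-update {country}` to update it, "
        "or confirm you want to start over."
    )
```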

## Examples

```
/employment-legal:expansion-kickoff Germany
```

```
/employment-legal:expansion-kickoff
(skill will ask which country)
```

> The detailed EOR vs. entity framework, cross-functional questions, briefing
> templates, and tracker schema live in the `international-expansion`
> reference skill. Load it before doing substantive work.
