---
name: expansion-update
description: >
  Update the status of an in-progress international expansion project —
  recalculates what is now unblocked, flags anything overdue, and surfaces
  the next priorities. Use when work has happened since the last session and
  the expansion tracker needs to reflect the current state.
argument-hint: "[country name]"
---

# /expansion-update

Returns to an open expansion tracker and updates item status based on what
has happened since the last session. Recalculates what is now unblocked,
flags anything overdue, and surfaces the next priorities.

## Instructions

1. Load `~/.claude/plugins/config/claude-for-legal/employment-legal/CLAUDE.md`.

2. Identify the tracker file:
   `~/.claude/plugins/config/claude-for-legal/employment-legal/expansion-[slug].yaml`.
   If no country was given and multiple trackers exist, ask which country to
   update. If the file doesn't exist, respond: "No expansion tracker found for
   [country]. Run `/employment-legal:expansion-kickoff [country]` to start one."

3. Read the tracker. Show the current state:

```
[Country] Expansion — last updated [date]
Open: [N] | In progress: [N] | Done: [N] | Blocked: [N]

Next priorities (open items with earliest due dates or highest-dependency):
  [item] — owner: [owner]
  [item] — owner: [owner]
  [item] — owner: [owner]
```

4. Ask for updates in a single prompt — do not ask about each item one by one:

   > Which items have moved since we last looked? Tell me what's changed
   > (e.g., "EOR decision made — going with Deel", "outside counsel engaged —
   > call scheduled for Thursday", "PE analysis still open, waiting on tax").
   > You can also add new items or change due dates.

5. Apply the updates to the tracker items (the file is written in step 7). For
   each item newly marked `done`, check whether it unblocks other items and
   flag those as now actionable.

6. If any item has a due date that has passed and is still `open` or
   `in-progress`, flag it:

```
⚠️ Overdue: [item] — was due [date], owner: [owner]
```

7. Write the updated tracker. Confirm:

```
Tracker updated — [N] items closed, [N] still open.
Next priority: [top open item].
```

## Examples

```
/employment-legal:expansion-update Germany
```

```
/employment-legal:expansion-update
(will ask which country if multiple trackers exist)
```
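
The two invocations above differ only in how the tracker file is found. A
minimal sketch of that lookup follows; the directory and the
`expansion-[slug].yaml` pattern come from step 2, the slug rule
(lowercase-hyphenated) comes from the tracker format in the
`international-expansion` reference skill, and the function names are the
sketch's own.

```python
import re
from pathlib import Path
from typing import List, Optional

TRACKER_DIR = "~/.claude/plugins/config/claude-for-legal/employment-legal"


def slugify(country: str) -> str:
    """Slug rule: lowercase-hyphenated."""
    return re.sub(r"\s+", "-", country.strip().lower())


def find_trackers(country: Optional[str] = None,
                  directory: str = TRACKER_DIR) -> List[Path]:
    """Hypothetical helper: return candidate tracker files."""
    root = Path(directory).expanduser()
    if country:
        # A named country maps to exactly one expected file.
        path = root / f"expansion-{slugify(country)}.yaml"
        return [path] if path.is_file() else []
    # No argument: list every tracker so the caller can ask which to use.
    return sorted(root.glob("expansion-*.yaml"))
```

An empty result for a named country corresponds to the "No expansion tracker
found" response, and more than one result corresponds to asking which country.
Using a lone tracker without asking is one reasonable reading of the second
example, not a stated rule.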

> Detailed tracker schema, item-status rules, and dependency logic live in the
> `international-expansion` reference skill — load it before doing substantive
> work.
