---
name: handbook-updates
description: >
  Diff a proposed handbook change against the current version, flag ripple
  effects and state supplement impacts. Use when user says "update the
  handbook", "add this to the handbook", "handbook change", or has a policy
  ready for insertion.
---

# Handbook Updates

## Matter context

Check `## Matter workspaces` in the practice-level CLAUDE.md. If `Enabled` is `✗` (the default for in-house users), skip the rest of this paragraph: skills use practice-level context and the matter machinery is invisible. If it is enabled and there is no active matter, ask: "Which matter is this for? Run `/employment-legal:matter-workspace switch <slug>` or say `practice-level`." Load the active matter's `matter.md` for matter-specific context and overrides. Write outputs to the matter folder at `~/.claude/plugins/config/claude-for-legal/employment-legal/matters/<matter-slug>/`. Never read another matter's files unless `Cross-matter context` is `on`.
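
The branching above can be sketched as two small checks. This is a minimal sketch, assuming the `Enabled` and `Cross-matter context` settings have already been read into booleans. The function names, the returned labels, and the slug `example-matter` are hypothetical; only the folder path comes from this skill.

```python
from pathlib import PurePosixPath
from typing import Optional, Tuple

# Matter folders live under this path. "~" is left unexpanded in this sketch.
MATTERS_ROOT = PurePosixPath(
    "~/.claude/plugins/config/claude-for-legal/employment-legal/matters"
)


def resolve_scope(
    enabled: bool, active_matter: Optional[str]
) -> Tuple[str, Optional[PurePosixPath]]:
    """Hypothetical helper: return (scope label, matter output folder or None)."""
    if not enabled or active_matter == "practice-level":
        return "practice", None  # use practice-level context only
    if active_matter is None:
        return "ask", None  # ask the user which matter this is for
    return "matter", MATTERS_ROOT / active_matter


def may_read(target: str, active_matter: str, cross_matter_on: bool) -> bool:
    """Hypothetical helper: other matters are readable only with cross-matter on."""
    return target == active_matter or cross_matter_on


# "example-matter" is a hypothetical slug.
print(resolve_scope(True, "example-matter"))
```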

---

## Purpose

Handbook changes have ripple effects. Change the PTO policy and you've affected the final pay calculation, the leave policy cross-reference, and three state supplements. This skill finds the ripples before they become inconsistencies.

## Load context

Read `~/.claude/plugins/config/claude-for-legal/employment-legal/CLAUDE.md` for the handbook location, the list of state supplements, and the update cadence.

## Workflow

### Step 1: Get the change

- What section is changing?
- What's the new language?
- Why? (Legal requirement, policy decision, cleanup)

### Step 2: Diff against current

Read the current handbook section. Show the diff:

```diff
- [old language]
+ [new language]
```
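
One way to produce a diff in this shape is a line-level comparison. This is a minimal sketch using Python's `difflib.ndiff`, assuming both versions of the section are available as plain text. The `section_diff` name and the PTO wording are hypothetical.

```python
import difflib


def section_diff(old: str, new: str) -> str:
    """Hypothetical helper: mark lines "- " (removed), "+ " (added), or "  " (unchanged)."""
    lines = difflib.ndiff(old.splitlines(), new.splitlines())
    # ndiff also emits "? " hint lines marking changed characters; drop them.
    return "\n".join(line for line in lines if not line.startswith("? "))


# Hypothetical policy text, for illustration only.
old_text = "Employees accrue 15 days of PTO per year.\nUnused PTO carries over."
new_text = "Employees accrue 12 days of PTO per year.\nUnused PTO carries over."
print(section_diff(old_text, new_text))
```

Keeping the unchanged lines gives the reviewer the surrounding language. If a section is stored as one long paragraph, splitting it into sentences first keeps a one-word edit from showing up as a full rewrite.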

### Step 3: Find cross-references

Search the handbook for references to the changed section:

- Other policies that cite this one ("see the PTO policy for accrual rates")
- Defined terms that this section uses or defines
- State supplements that modify this section

For each cross-reference, ask whether it still makes sense after the change. Flag any that break.
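
The search itself can start as a plain keyword pass. This is a minimal sketch, assuming the handbook and its supplements are loaded as a mapping from section name to text and that the search terms (section title, defined terms) are chosen by hand. The `find_references` name and all sample sections are hypothetical.

```python
import re
from typing import Dict, List, Tuple


def find_references(
    sections: Dict[str, str], changed: str, terms: List[str]
) -> List[Tuple[str, int, str]]:
    """Hypothetical helper: list (section, line number, line) for each mention of a term."""
    if not terms:
        return []
    # Match whole terms only, ignoring case.
    alternatives = "|".join(re.escape(term) for term in terms)
    pattern = re.compile(rf"(?<!\w)(?:{alternatives})(?!\w)", re.IGNORECASE)
    hits = []
    for name, text in sections.items():
        if name == changed:
            continue  # skip the section being edited
        for number, line in enumerate(text.splitlines(), start=1):
            if pattern.search(line):
                hits.append((name, number, line.strip()))
    return hits


# Hypothetical handbook content, for illustration only.
handbook = {
    "PTO": "Employees accrue PTO each pay period.",
    "Leave": "Leave may be unpaid.\nSee the PTO policy for accrual rates.",
    "Final pay": "Accrued paid time off is addressed at separation.",
    "Dress code": "Business casual.",
}
for hit in find_references(handbook, "PTO", ["PTO", "paid time off"]):
    print(hit)
```

A keyword pass only produces candidates. It misses paraphrased references ("vacation balance"), so each related section still needs a read.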

### Step 4: State supplement impact

For each state supplement listed in `~/.claude/plugins/config/claude-for-legal/employment-legal/CLAUDE.md`, ask:

- Does this supplement modify the section being changed?
- Does the change make the supplement obsolete, wrong, or incomplete?
- Does the change create a need for a *new* supplement in a state that didn't need one before?
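
This is a minimal sketch of the first question, assuming two inputs this skill does not define: a list of states the handbook covers and a mapping from each state to the sections its supplement modifies. The `triage_states` name and the state labels are hypothetical.

```python
from typing import Dict, List, Set, Tuple


def triage_states(
    states: List[str], supplements: Dict[str, Set[str]], changed: str
) -> Tuple[List[str], List[str]]:
    """Hypothetical helper: split states by whether a supplement modifies the section."""
    review_existing = []  # a supplement modifies the section being changed
    check_for_new = []  # no supplement modifies the section being changed
    for state in states:
        if changed in supplements.get(state, set()):
            review_existing.append(state)
        else:
            check_for_new.append(state)
    return review_existing, check_for_new


# Hypothetical inputs: State C has no supplement at all.
covered_states = ["State A", "State B", "State C"]
supplement_map = {"State A": {"PTO", "Final pay"}, "State B": {"Leave"}}
print(triage_states(covered_states, supplement_map, "PTO"))
```

Iterating over every covered state, not only the states with supplements, is what surfaces the third question. The answers to the second and third questions remain legal judgments.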

### Step 5: Promise check

Does the change reduce something the old version promised?

If yes, that's a risk. Some states treat handbook policies as contractual. Reducing a benefit may take more than updating the document: it may require advance notice or consideration, and in some cases the reduction can't apply retroactively.

Flag this, but don't block the change.
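
A rough text heuristic can point at language worth a closer read. This is a minimal sketch, assuming that changed quantities and dropped commitment words are useful signals. The unit list, the word list, the `promise_signals` name, and the sample text are all hypothetical, and an empty result does not clear the change.

```python
import re
from typing import List, Tuple

# Assumed, non-exhaustive lists of units and commitment words.
QUANTITY = re.compile(
    r"(\d+(?:\.\d+)?)\s*(days?|hours?|weeks?|percent|%)(?!\w)", re.IGNORECASE
)
COMMITMENT = re.compile(r"\b(?:will|shall|entitled to)\b", re.IGNORECASE)


def quantities(text: str) -> List[Tuple[float, str]]:
    """Hypothetical helper: extract (amount, singular unit) pairs in sorted order."""
    return sorted(
        (float(amount), unit.lower().rstrip("s"))
        for amount, unit in QUANTITY.findall(text)
    )


def promise_signals(old: str, new: str) -> List[str]:
    """Hypothetical helper: list reasons to check for a reduced promise."""
    signals = []
    if quantities(old) != quantities(new):
        signals.append("quantities changed")
    if len(COMMITMENT.findall(new)) < len(COMMITMENT.findall(old)):
        signals.append("fewer commitment words")
    return signals


# Hypothetical policy text, for illustration only.
before = "The company will pay out up to 40 hours of unused PTO."
after = "The company may pay out up to 24 hours of unused PTO."
print(promise_signals(before, after))
```

The sketch flags any changed quantity rather than only decreases, because a larger number (a longer waiting period, for example) can also reduce a benefit.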

## Output

```markdown
## Handbook Update: [Section name]

### Change

[diff]

### Cross-reference impact

| Section | References changed section | Still accurate? | Fix needed |
|---|---|---|---|
| [name] | [how] | ✅/⚠️ | [what] |

### State supplement impact

| State | Current supplement | After change | Action |
|---|---|---|---|
| [state] | [what it says] | [still valid / obsolete / needs update] | [none / update / new supplement needed] |

### Promise check

[If reducing a benefit: flag + jurisdictional risk note]

### Ready to publish

- [ ] Cross-references updated
- [ ] State supplements updated
- [ ] [If benefit reduction: notice/consideration addressed]
- [ ] Version number and date updated
- [ ] Acknowledgment process (if required)
```

## What this skill does not do

- Approve handbook changes. HR/legal leadership does.
- Communicate changes to employees.
- Track acknowledgments.
