---
name: hiring-review
description: >
  Review an offer letter and any restrictive covenants — jurisdiction check
  included. Substantive rules (covenant enforceability, pay-transparency,
  salary-history limits, exemption criteria) are researched per hire, not
  stored. Use when the user says "review this offer", "can we use a
  non-compete here", "check this offer letter", "hiring in [state]", or
  attaches an offer.
argument-hint: "[offer letter file, or describe the hire]"
---

# /hiring-review

1. Load `~/.claude/plugins/config/claude-for-legal/employment-legal/CLAUDE.md` → jurisdictional footprint, hiring review triggers, restrictive covenant policy.
2. Use the workflow below.
3. Check: jurisdiction, classification, restrictive covenants, background check compliance.
4. Flag anything that hits the jurisdiction-specific escalation table.

---

## Matter context

**Matter context.** Check `## Matter workspaces` in the practice-level CLAUDE.md. If `Enabled` is `✗` (the default for in-house users), skip the rest of this paragraph — skills use practice-level context and the matter machinery is invisible. If enabled and there is no active matter, ask: "Which matter is this for? Run `/employment-legal:matter-workspace switch <slug>` or say `practice-level`." Load the active matter's `matter.md` for matter-specific context and overrides. Write outputs to the matter folder at `~/.claude/plugins/config/claude-for-legal/employment-legal/matters/<matter-slug>/`. Never read another matter's files unless `Cross-matter context` is `on`.
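
The branching above can be sketched as two small functions. This is a minimal sketch, assuming the `Enabled` and `Cross-matter context` settings have already been parsed into booleans. The function names and mode strings are hypothetical; only the folder path comes from this skill.

```python
from pathlib import PurePosixPath
from typing import Optional

# Matter folder root from the paragraph above ("~" is left unexpanded here).
MATTERS = PurePosixPath(
    "~/.claude/plugins/config/claude-for-legal/employment-legal/matters"
)


def resolve_context(
    enabled: bool, active_matter: Optional[str]
) -> tuple[str, Optional[PurePosixPath]]:
    """Hypothetical helper: return (mode, output folder)."""
    if not enabled or active_matter == "practice-level":
        return "practice-level", None  # no matter folder is involved
    if active_matter is None:
        return "ask", None  # ask the user which matter this is for
    return "matter", MATTERS / active_matter


def may_read(target: str, active: str, cross_matter: bool) -> bool:
    """Hypothetical helper: other matters are readable only with cross-matter on."""
    return target == active or cross_matter
```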

---

## Purpose

Offer letters are mostly boilerplate until they're not. The jurisdiction check
and the restrictive-covenant check are where this skill earns its keep. The
skill does not state the law — every jurisdiction-specific rule is researched
and cited at the time of review.

## Load context

Read `~/.claude/plugins/config/claude-for-legal/employment-legal/CLAUDE.md` → jurisdictional footprint, hiring review triggers, restrictive
covenant policy, offer letter template location.

## Output header

Prepend the work-product header from `~/.claude/plugins/config/claude-for-legal/employment-legal/CLAUDE.md` → `## Outputs` (it differs by user role — see `## Who's using this`).

## Workflow

### Step 1: Jurisdiction

Where will this person work? Not where HQ is — where *they* are.

If remote: their home state/country governs. If hybrid: usually their home
state, but check the offer letter's choice-of-law clause, which may or may not
be enforceable where the employee actually works.

Check the jurisdiction table in `~/.claude/plugins/config/claude-for-legal/employment-legal/CLAUDE.md` for this state/country. If it's
not in the table, it's a new jurisdiction. Flag it: "First hire in [state]. The
jurisdiction table doesn't cover this. Research needed before offer goes out."
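
A minimal sketch of this step, showing that HQ never enters the decision. `Hire`, its fields, and `jurisdiction_check` are hypothetical. It assumes the jurisdiction table has been reduced to a set of names.

```python
from dataclasses import dataclass
from typing import Optional


@dataclass
class Hire:  # hypothetical record of the facts this step needs
    arrangement: str  # assumed values: "onsite", "remote", "hybrid"
    home: str
    office: str
    choice_of_law: Optional[str] = None


def jurisdiction_check(hire: Hire, table: set[str]) -> tuple[str, list[str]]:
    """Return the working jurisdiction and any flags for the review."""
    # Remote and hybrid default to the home state; onsite uses the office.
    location = hire.office if hire.arrangement == "onsite" else hire.home
    flags = []
    # Hybrid: check the choice-of-law clause (may or may not hold up).
    if (
        hire.arrangement == "hybrid"
        and hire.choice_of_law
        and hire.choice_of_law != location
    ):
        flags.append(
            f"Choice-of-law clause names {hire.choice_of_law}, not {location}."
        )
    if location not in table:
        flags.append(
            f"First hire in {location}. The jurisdiction table doesn't cover "
            "this. Research needed before offer goes out."
        )
    return location, flags
```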

### Step 2: Classification

Exempt or non-exempt? The offer should say, and the role should support it.

| Test | Check |
|---|---|
| Salary basis | Paid a fixed salary regardless of hours? |
| Salary level | Above the applicable federal and state thresholds? |
| Duties test | Does the role actually involve the exempt duties? |

> **Research before calling exemption.** Identify the currently operative
> salary thresholds (federal and state — several states index annually and
> several have tiered thresholds by employer size) and the applicable duties
> test(s) for the role. Cite primary sources. Verify currency.

If the offer says exempt but the role description does not show the exempt
duties, flag it. Misclassification is expensive.
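
The three tests can be sketched as one check in which every threshold arrives as a researched input, never a stored constant. The function and parameter names are hypothetical. The sketch assumes the exemption at issue requires all three tests; whether it does is itself a research question.

```python
def exemption_flags(
    offer_says_exempt: bool,
    salary_basis: bool,
    annual_salary: float,
    thresholds: dict[str, float],  # researched per hire: jurisdiction -> amount
    duties_met: bool,
) -> list[str]:
    """Hypothetical helper: list reasons an 'exempt' label may not hold."""
    if not offer_says_exempt:
        return []  # nothing to test; the offer claims no exemption
    flags = []
    # Assumption: this exemption needs salary basis, salary level, and duties.
    if not salary_basis:
        flags.append("Salary basis not met")
    if not thresholds:
        flags.append("Thresholds not researched")
    for name, amount in thresholds.items():
        if annual_salary < amount:
            flags.append(f"Below {name} threshold")
    if not duties_met:
        flags.append("Duties test not met")
    return flags


# Made-up amounts for illustration only; these are not real thresholds.
example = exemption_flags(
    True, True, 55_000, {"federal": 50_000, "state": 60_000}, True
)
```

Checking each threshold separately means clearing the federal figure cannot hide a miss on a higher state figure.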

### Step 3: Restrictive covenants

If the offer includes a non-compete, customer non-solicit, employee
non-solicit, or confidentiality/IP assignment:

> **Research enforceability before advising.** For the employee's jurisdiction,
> identify the currently operative rules on each restrictive covenant in the
> offer. Non-compete enforceability in particular has shifted in multiple
> states in recent years through legislation, agency action, and litigation —
> do not rely on prior memory of which states permit non-competes. Note:
> - The specific type of covenant (non-compete, customer non-solicit, employee
>   non-solicit, confidentiality/trade-secret, IP assignment) — each has its
>   own rules.
> - Any salary or income threshold that conditions enforceability.
> - Any notice, consideration, or garden-leave requirements.
> - Any industry-specific carve-outs (e.g., healthcare, broadcasting).
> - Duration and geographic-scope reasonableness tests.
> - Choice-of-law and choice-of-forum enforceability for out-of-state covenants.
>
> Cite primary sources. Verify currency.

Check the restrictive covenant policy in `~/.claude/plugins/config/claude-for-legal/employment-legal/CLAUDE.md`: does this hire get a covenant at all?
Some companies use them selectively. Apply the house policy first, then
overlay the researched jurisdiction rules.
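
A minimal sketch of that ordering: house policy screens each covenant before any jurisdiction finding is consulted. `Finding`, `covenant_call`, and the result strings are hypothetical, and only one enforceability condition (an income threshold) is modeled.

```python
from dataclasses import dataclass
from typing import Optional


@dataclass
class Finding:  # hypothetical: one researched result per covenant type
    permitted: bool
    cite: str
    income_floor: Optional[float] = None  # other conditions omitted for brevity


def covenant_call(
    covenant: str,
    house_allows: set[str],
    research: dict[str, Finding],
    income: float,
) -> str:
    """Hypothetical helper: house policy first, then the jurisdiction overlay."""
    if covenant not in house_allows:
        return "remove: house policy"
    finding = research.get(covenant)
    if finding is None:
        return "research needed"  # never fall back on memory
    if not finding.permitted:
        return f"flag: not permitted ({finding.cite})"
    if finding.income_floor is not None and income < finding.income_floor:
        return f"flag: below income threshold ({finding.cite})"
    return f"continue review ({finding.cite})"
```

Keying `research` by covenant type keeps a non-compete finding from being applied to a non-solicit, since each has its own rules.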

> **No silent supplement.** If a research query to the configured legal research tool returns few or no results for the jurisdiction's exemption thresholds, restrictive-covenant rules, pay-transparency law, or any other item you're researching, report what was found and stop. Do NOT fill the gap from web search or model knowledge without asking. Say: "The search returned [N] results from [tool]. Coverage appears thin for [jurisdiction / topic]. Options: (1) broaden the search query, (2) try a different research tool, (3) search the web — results will be tagged `[web search — verify]` and should be checked against a primary source before relying, or (4) flag as unverified and stop. Which would you like?" A lawyer decides whether to accept lower-confidence sources.
>
> **Source attribution.** Tag every citation in the review with where it came from: `[Westlaw]`, `[CourtListener]`, or the MCP tool name for citations retrieved from a legal research connector; `[web search — verify]` for web-search citations; `[model knowledge — verify]` for citations recalled from training data; `[user provided]` for citations the user supplied. Citations tagged `verify` carry higher fabrication risk and should be checked first. Never strip or collapse the tags.
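
The stop rule and the tagging rule can be sketched together. The helper names and the source keys are hypothetical; the tag text comes from the rule above. The rule gives no number for "few", so the caller passes the cutoff.

```python
# Fixed tags from the rule above; \u2014 is the dash inside the tag text.
FIXED_TAGS = {  # the keys are hypothetical labels
    "web": "[web search \u2014 verify]",
    "model": "[model knowledge \u2014 verify]",
    "user": "[user provided]",
}


def tag(citation: str, source: str) -> str:
    """Append the source tag; any other source is treated as a connector name."""
    return f"{citation} {FIXED_TAGS.get(source, f'[{source}]')}"


def check_order(tagged: list[str]) -> list[str]:
    """Move 'verify' citations to the front so they are checked first."""
    return sorted(tagged, key=lambda c: not c.endswith("verify]"))


def must_stop_and_ask(result_count: int, minimum: int) -> bool:
    """True when coverage is thin. The caller sets what counts as 'few'."""
    return result_count < minimum
```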

### Step 4: Jurisdiction-specific requirements

Check the `~/.claude/plugins/config/claude-for-legal/employment-legal/CLAUDE.md` table for this jurisdiction. Common categories to
research for each hire:

- **Pay transparency** — does the jurisdiction require a salary range in the
  posting? If so, is this offer within the posted range? Research the current
  rule (including any recent amendments or new enforcement guidance).
- **Ban-the-box** — does the jurisdiction or locality restrict the timing or
  scope of criminal-history inquiries?
- **Salary-history limits**: does the jurisdiction restrict asking about or
  relying on prior salary? Research current rules and recent amendments.
- **Required offer-letter or onboarding notices** — some jurisdictions require
  specific notices at offer or hire (wage-notice statutes, sick-leave notices,
  etc.). Research what is currently required and whether a template exists.

Cite primary sources. Verify currency.
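
As one example, the pay-transparency category can be sketched as below. `pay_range_flag` and its messages are hypothetical. It assumes `None` means the rule has not been researched yet and that the posted range includes its endpoints.

```python
from typing import Optional


def pay_range_flag(
    range_required: Optional[bool],  # None = not yet researched (assumption)
    posted: Optional[tuple[float, float]],
    offer: float,
) -> Optional[str]:
    """Hypothetical helper: return a flag, or None when nothing fires."""
    if range_required is None:
        return "Research needed: pay-transparency rule"
    if not range_required:
        return None
    if posted is None:
        return "Posting had no salary range"
    low, high = posted
    if not low <= offer <= high:  # assumption: endpoints are inclusive
        return "Offer is outside the posted range"
    return None
```

Keeping "not researched" distinct from "not required" stops a research gap from reading as a pass.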

### Step 5: Offer letter content

Read the letter. First settle whether at-will language belongs in it, then run the checklist that closes this step.

**Employment-at-will is US-only.** "At-will" means either party can terminate without cause or notice (subject to statutory exceptions). The concept does not carry over outside the US. By jurisdiction:

- **US (most states):** At-will is the default. Offer letters often include "at-will" language to defeat implied-contract arguments. Check that it's present if US.
- **Montana:** Not at-will — Wrongful Discharge from Employment Act requires cause after probation.
- **UK:** No at-will. Employees have statutory protections from day 1 (unfair dismissal after 2 years of service, automatic unfair dismissal for protected reasons from day 1). The offer letter must contain the written statement of particulars (ERA 1996 s.1): pay, hours, notice period, holidays, pension, disciplinary/grievance procedures.
- **EU:** No at-will. Termination requires cause, notice, and often works council consultation or collective redundancy procedures. The offer letter requirements vary by member state but notice periods and written particulars are standard.
- **Australia:** No at-will. Fair Work Act minimum notice periods, unfair dismissal protections, NES.
- **Canada:** No at-will. Common law reasonable notice (can be months), ESA minimums, wrongful dismissal exposure.
- **Singapore, other APAC:** No at-will. Employment Act and contract-based protections.

**Check for at-will language ONLY if the jurisdiction is US.** For non-US jurisdictions, check instead for: notice period (and whether it meets statutory minimum), the written-statement particulars the jurisdiction requires, probation period terms, and any jurisdiction-specific mandatory clauses.

**Never recommend adding at-will language to a non-US offer letter.** It's legally meaningless, it can conflict with mandatory statutory terms, and it signals to the employee's lawyer that the employer didn't understand the jurisdiction.

- At-will language present and not undermined elsewhere (US only, subject to the Montana exception above)
- Contingencies clear (background check, reference, I-9 if US / right-to-work verification for the applicable jurisdiction)
- Start date, title, salary, reporting structure stated
- Equity terms (if any) consistent with the plan
- Integration clause so the letter is the whole deal
- For non-US: notice period meets statutory minimum, jurisdiction's required written-statement particulars included, probation period compliant with local rules
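
The at-will branch of this checklist can be sketched as below. `at_will_items`, the country and state codes, and the message text are hypothetical. The property to preserve is that no non-US path ever recommends adding at-will language.

```python
from typing import Optional

# What to check instead of at-will language outside the US.
NON_US_CHECKS = [
    "Notice period meets statutory minimum",
    "Required written-statement particulars included",
    "Probation terms comply with local rules",
    "Jurisdiction-specific mandatory clauses included",
]


def at_will_items(
    country: str, state: Optional[str], has_at_will: bool
) -> list[str]:
    """Hypothetical helper: review items for the at-will question."""
    if country != "US":  # assumed country code
        return list(NON_US_CHECKS)
    if state == "MT":  # Montana exception: missing language is not a defect
        return ["Review at-will language against Montana law"] if has_at_will else []
    return [] if has_at_will else ["At-will language missing"]
```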

## Output

> **Jurisdiction assumption.** This review applies the rules of the employee's work jurisdiction identified in Step 1. Enforceability of restrictive covenants, exemption thresholds, pay-transparency obligations, salary-history limits, and required notices vary materially by state and locality, and several have shifted recently. If the candidate's work location changes, or the role spans jurisdictions, this review may not apply as written.

```markdown
[WORK-PRODUCT HEADER — per plugin config ## Outputs — differs by role; see `## Who's using this`]

## Hiring Review: [Candidate] — [Role] — [Jurisdiction]

**Overall:** [Clear to send | Changes needed | Escalate]

### Jurisdiction: [State/Country]
[Jurisdiction table entry. Any auto-escalate triggers that fire.]

### Classification
[Exempt/non-exempt call, grounded in researched thresholds and duties test.
Any flags.]

### Restrictive covenants
[If any. Enforceability call per researched jurisdiction rules, with pinpoint
cites and currency note. Suggested changes.]

### Jurisdiction-specific requirements
[Pay transparency, notices, salary-history rules, etc. — each researched and
cited, or flagged as needing research.]

### Offer letter
[Any issues with the letter itself]

### Action items
- [ ] [specific change needed before sending]
```

## Consequential-action gate (make an offer)

**Before producing a "Clear to send" recommendation or a final offer letter for signature:** Read `## Who's using this` in `~/.claude/plugins/config/claude-for-legal/employment-legal/CLAUDE.md`. If the Role is **Non-lawyer**, say:

> Making an offer has legal consequences — the letter is a contract, and restrictive covenants, classification, and jurisdiction-specific terms are difficult to reset once sent. Have you reviewed this offer with an attorney? If yes, proceed. If no, here's a brief to bring to them:
>
> - Candidate, role, jurisdiction (where they'll actually work)
> - Classification call (exempt/non-exempt) and why
> - Restrictive covenants in the offer and the enforceability analysis
> - Jurisdiction-specific requirements that apply (pay transparency, wage notices, salary-history rules)
> - Open questions and what's unresolved
> - What could go wrong (misclassification liability, unenforceable non-compete, missing required notice, conflicting at-will language)
> - What to ask the attorney (is this the right form for this jurisdiction; can we use our standard non-compete here; what notices need to go with the letter)
>
> If you need to find an attorney, solicitor, barrister, or other authorised legal professional: contact your professional regulator (state bar in the US, SRA/Bar Standards Board in England & Wales, Law Society in Scotland/NI/Ireland/Canada/Australia, or your jurisdiction's equivalent) for a referral service.

Do not produce a "Clear to send" output past this gate without an explicit yes. An output marked DRAFT and flagged for attorney review is fine.
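
A minimal sketch of the gate for the "Clear to send" case. `gated_output` and the draft label wording are hypothetical, and it assumes `None` stands for no answer yet.

```python
from typing import Optional


def gated_output(
    role: str, recommendation: str, attorney_reviewed: Optional[bool]
) -> str:
    """Hypothetical helper: hold 'Clear to send' until a non-lawyer says yes."""
    if role != "Non-lawyer" or recommendation != "Clear to send":
        return recommendation  # the gate does not apply
    if attorney_reviewed is True:  # only an explicit yes opens the gate
        return recommendation
    return "DRAFT: flagged for attorney review"  # assumed label wording
```

Silence and "no" take the same path, so the gate fails closed.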

---

## Close with the next-steps decision tree

End with the next-steps decision tree per CLAUDE.md `## Outputs`. Customize the options to what this skill just produced — the five default branches (draft the X, escalate, get more facts, watch and wait, something else) are a starting point, not a lock-in. The tree is the output; the lawyer picks.

## What this skill does not do

- Draft the offer letter — reviews it.
- Make the hire decision — checks the paperwork.
- State restrictive-covenant or exemption rules from memory — every
  jurisdiction-specific call is based on researched, cited sources verified
  for currency.
- Research a new jurisdiction in depth on its own — flags that research is
  needed, and uses `wage-hour-qa` or outside counsel to fill in.
