---
name: internal-investigation
description: >
  Reference: shared framework for managing internal investigations from intake
  through final memo — privileged investigation log, document processing with
  needle-finding, source coverage tracking, Q&A against the log, memo drafting,
  and audience summaries. Loaded by /investigation-open, /investigation-add,
  /investigation-query, /investigation-memo, and /investigation-summary; not
  invoked directly.
user-invocable: false
---

# Internal Investigation Skill

## Matter context

**Matter context.** Check `## Matter workspaces` in the practice-level CLAUDE.md. If `Enabled` is `✗` (the default for in-house users), skip the rest of this paragraph — skills use practice-level context and the matter machinery is invisible. If enabled and there is no active matter, ask: "Which matter is this for? Run `/employment-legal:matter-workspace switch <slug>` or say `practice-level`." Load the active matter's `matter.md` for matter-specific context and overrides. Write outputs to the matter folder at `~/.claude/plugins/config/claude-for-legal/employment-legal/matters/<matter-slug>/`. Never read another matter's files unless `Cross-matter context` is `on`.

---

## Output header

Prepend the work-product header from `~/.claude/plugins/config/claude-for-legal/employment-legal/CLAUDE.md` → `## Outputs` (it differs by user role — see `## Who's using this`). Every file, log, memo, and summary produced by this skill opens with that header.

> **Distribution discipline.** Every file this skill creates — log entries, memo drafts, audience summaries, document notes — inherits the privilege and confidentiality status of the underlying investigation. Distribution beyond the privilege circle (forwarding to non-attorneys outside the investigation team, cc'ing HR without scoping, handing to the business side) can waive privilege over the entire investigation. Store these files where privileged materials live, label per the work-product header, and make every distribution decision deliberately.

## ⚠️ Privilege notice — read before proceeding

**Marking does not create privilege.** The header above reflects the intended
protection and is important to include — but it does not itself establish
privilege. Whether any given output is actually privileged depends on whether
the investigation is attorney-directed, the purpose for which documents are
created, and how they are subsequently used or disclosed.

**Before opening a matter, confirm:** Is this investigation attorney-directed?
If it is not — if HR is running it with legal in an advisory role, or if it was
not initiated at the direction of counsel for the purpose of obtaining legal advice —
the privilege analysis changes materially and this skill's default labeling may
be misleading. Flag that question to the attorney before creating any log or file.

If there is any doubt about privilege applicability, the attorney should resolve it
before investigation files are created. Improperly labeled materials can create
problems in discovery if privilege is later challenged.

---

## Purpose

Internal investigations fail in two ways: coverage gaps (sources that were
never gathered) and synthesis gaps (evidence that was gathered but never
connected). This skill handles both — it tracks what has and hasn't been
gathered, processes document dumps to surface what matters without burying
the attorney, and maintains a structured log that can be turned into a
privileged memo at any point.

## Privilege note

All files created by this skill carry the work-product header described under
Output header. See the privilege notice near the top of this skill for the
full caveat on what that marking does and does not do.

## Load context

Read `~/.claude/plugins/config/claude-for-legal/employment-legal/CLAUDE.md` for the escalation table and any investigation protocols noted there.

---

## Mode 1: Open a new matter

Triggered by `/employment-legal:investigation-open` or "open an investigation"
or "start an investigation into".

### Step 1 — Intake

Ask the following in a single block:

> To open the investigation log I need a few things:
>
> **The matter**
> - What is the allegation or concern in plain terms?
> - Who is the complainant (or what triggered this — complaint, tip, audit,
>   manager observation)?
> - Who is the respondent or subject?
> - What is the approximate timeframe the alleged conduct occurred?
> - Is this attorney-directed? (If yes: work product protection applies.
>   If no: flag privilege risk before proceeding.)
>
> **Investigation type** (helps me suggest the right sources checklist)
> - HR: harassment / discrimination / retaliation
> - Financial misconduct: expense fraud / procurement irregularities / embezzlement
> - Executive misconduct: COI / undisclosed relationships / governance failures
> - Whistleblower: retaliation for protected activity
> - Other: describe briefly
>
> **Representation and employer status** (surfaces parallel legal frameworks
> that change interview procedure)
> - Is the respondent, the complainant, or any anticipated witness represented
>   by a union or covered by a collective bargaining agreement? (If yes, flag
>   for Weingarten research — representational rights at investigatory
>   interviews may apply and change the interview protocol.)
> - Is the company a public employer (government entity, public university,
>   state or municipal agency) or otherwise acting under color of state law?
>   (If yes, flag for Garrity research — compelled statements in public-sector
>   investigations have special use-immunity consequences and change how
>   interviews must be conducted and documented.)

If either flag fires, research the applicable rules (NLRA / state
public-sector labor statutes for Weingarten; 5th Amendment and the Garrity
line of cases, plus any state analogs) before conducting interviews. Cite
primary sources. Verify currency. Do not interview until the protocol is
adjusted.
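
The hold on interviews can be sketched as a small check. The function and
parameter names are hypothetical, and the sketch only tracks whether each flag
has been addressed; it does not decide whether Weingarten or Garrity applies.

```python
# Hypothetical helpers; names and parameters are illustrative only.
def research_flags(union_or_cba: bool, public_employer: bool) -> list[str]:
    """Return the research topics raised by the two intake answers."""
    flags = []
    if union_or_cba:
        flags.append("Weingarten")
    if public_employer:
        flags.append("Garrity")
    return flags


def interviews_may_proceed(flags: list[str], adjusted_for: set[str]) -> bool:
    """True only when the protocol has been adjusted for every flag raised."""
    return all(flag in adjusted_for for flag in flags)


# A public university with unionized staff raises both flags.
flags = research_flags(union_or_cba=True, public_employer=True)
ready = interviews_may_proceed(flags, adjusted_for={"Weingarten"})  # False
```

Adjusting the protocol for one flag does not release the hold while the other
is still outstanding.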

### Step 2 — Create the matter directory and files

Create the following files:

`~/.claude/plugins/config/claude-for-legal/employment-legal/investigation-[matter-slug]/log.yaml`:

```yaml
# [WORK-PRODUCT HEADER — per plugin config ## Outputs — differs by role; see `## Who's using this`]
matter: "[matter name]"
matter_slug: "[slug]"
opened: "[ISO date]"
attorney_directed: [true/false]
allegation: "[plain-language summary]"
complainant: "[name/role or anonymous]"
respondent: "[name/role]"
conduct_timeframe: "[approximate dates]"
investigation_type: "[HR/financial/executive/whistleblower/other]"
status: open
last_updated: "[ISO date]"

issues:
  - "[Issue 1 — derived from allegation, e.g. 'alleged hostile work environment']"
  - "[Issue 2 if applicable]"

entries: []

evidentiary_gaps: []
```

`~/.claude/plugins/config/claude-for-legal/employment-legal/investigation-[matter-slug]/sources-checklist.yaml`:

Generated from the investigation type. See sources checklist templates below.

`~/.claude/plugins/config/claude-for-legal/employment-legal/investigation-[matter-slug]/documents-reviewed.yaml`:

```yaml
# [WORK-PRODUCT HEADER — per plugin config ## Outputs — differs by role; see `## Who's using this`]
matter: "[matter name]"
total_reviewed: 0
total_surfaced: 0
last_updated: "[ISO date]"
documents: []
```
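
A minimal sketch of the scaffolding, shown for `documents-reviewed.yaml` only.
The slug rule and the helper names are assumptions (this skill does not define
how a slug is derived), and `header` stands in for the work-product header read
from the plugin config.

```python
import json
import re
from datetime import date
from pathlib import Path


def slugify(name: str) -> str:
    """Assumed slug rule: lowercase; runs of other characters become '-'."""
    return re.sub(r"[^a-z0-9]+", "-", name.lower()).strip("-")


def open_matter(base: Path, name: str, header: str) -> Path:
    """Hypothetical helper: create the folder and documents-reviewed.yaml."""
    folder = base / f"investigation-{slugify(name)}"
    # exist_ok=False raises FileExistsError rather than reusing a folder.
    folder.mkdir(parents=True, exist_ok=False)
    lines = [
        # The header goes first, as YAML comments.
        *(f"# {line}" for line in header.splitlines()),
        # JSON-style quoting escapes quotes and colons in the matter name.
        f"matter: {json.dumps(name, ensure_ascii=False)}",
        "total_reviewed: 0",
        "total_surfaced: 0",
        f'last_updated: "{date.today().isoformat()}"',
        "documents: []",
    ]
    path = folder / "documents-reviewed.yaml"
    path.write_text("\n".join(lines) + "\n", encoding="utf-8")
    return folder
```

Failing on an existing folder keeps a new matter from overwriting another
matter's log when two names produce the same slug.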

### Step 3 — Sources checklist

Generate the appropriate checklist based on investigation type. Present it
to the attorney and ask: "Does this fit your matter? Let me know if any items
are not applicable (I'll mark them N/A) or if there are additional sources
specific to this situation."

**HR investigation sources (harassment/discrimination/retaliation):**
```yaml
sources:
  - id: 1
    source: "Complainant interview"
    status: open
    notes: ""
  - id: 2
    source: "Respondent interview"
    status: open
    notes: ""
  - id: 3
    source: "Witness interviews — identify from complainant and respondent accounts"
    status: open
    notes: ""
  - id: 4
    source: "Email/messaging review — parties, relevant date range"
    status: open
    notes: ""
  - id: 5
    source: "HR records — respondent's performance history, prior complaints,
             prior discipline"
    status: open
    notes: ""
  - id: 6
    source: "Prior complaints — any prior complaints against respondent in
             HR system"
    status: open
    notes: ""
  - id: 7
    source: "Comparator data — how were similar situations handled"
    status: open
    notes: ""
  - id: 8
    source: "Relevant policies — harassment, code of conduct, reporting
             procedures (version in effect at time of alleged conduct)"
    status: open
    notes: ""
  - id: 9
    source: "Org chart and reporting relationships at time of alleged conduct"
    status: open
    notes: ""
  - id: 10
    source: "Calendar records — any meetings or events mentioned in accounts"
    status: open
    notes: ""
  - id: 11
    source: "Upjohn warning documentation — confirm interviews were preceded
             by Upjohn warnings and documented"
    status: open
    notes: ""
```

**Financial misconduct sources:**
```yaml
sources:
  - id: 1
    source: "Expense reports — subject, relevant period"
    status: open
    notes: ""
  - id: 2
    source: "Approval records — who approved the expenses or transactions"
    status: open
    notes: ""
  - id: 3
    source: "Vendor/contractor records — contracts, invoices, payment records"
    status: open
    notes: ""
  - id: 4
    source: "Financial system records — AP, GL entries for relevant accounts"
    status: open
    notes: ""
  - id: 5
    source: "Email/messaging review — subject, approvers, counterparties"
    status: open
    notes: ""
  - id: 6
    source: "Subject interview"
    status: open
    notes: ""
  - id: 7
    source: "Approver interviews"
    status: open
    notes: ""
  - id: 8
    source: "Counterparty/vendor interviews (if accessible)"
    status: open
    notes: ""
  - id: 9
    source: "Audit logs — system access logs for relevant accounts/systems"
    status: open
    notes: ""
  - id: 10
    source: "Prior audits or reviews covering the relevant period"
    status: open
    notes: ""
  - id: 11
    source: "Upjohn warning documentation"
    status: open
    notes: ""
```

**Executive misconduct sources:**
```yaml
sources:
  - id: 1
    source: "Subject interview"
    status: open
    notes: ""
  - id: 2
    source: "Board/compensation committee records — relevant resolutions,
             minutes, approvals"
    status: open
    notes: ""
  - id: 3
    source: "Employment agreement and any amendments"
    status: open
    notes: ""
  - id: 4
    source: "Equity records — grants, exercises, vesting"
    status: open
    notes: ""
  - id: 5
    source: "Expense reports and approval records"
    status: open
    notes: ""
  - id: 6
    source: "Email/messaging review — subject, relevant counterparties"
    status: open
    notes: ""
  - id: 7
    source: "Conflict of interest disclosures (or absence thereof)"
    status: open
    notes: ""
  - id: 8
    source: "Outside business activity records"
    status: open
    notes: ""
  - id: 9
    source: "Witness interviews — direct reports, peers, board members"
    status: open
    notes: ""
  - id: 10
    source: "Prior complaints or concerns raised about subject"
    status: open
    notes: ""
  - id: 11
    source: "Upjohn warning documentation"
    status: open
    notes: ""
```

**Whistleblower sources:**
```yaml
sources:
  - id: 1
    source: "Complainant interview"
    status: open
    notes: ""
  - id: 2
    source: "Original complaint or tip — written form if exists"
    status: open
    notes: ""
  - id: 3
    source: "Records related to the underlying allegation (the thing
             complainant blew the whistle on)"
    status: open
    notes: ""
  - id: 4
    source: "Records related to any adverse action taken against complainant
             after the protected activity"
    status: open
    notes: ""
  - id: 5
    source: "Decision-maker interviews — who made the adverse action decision"
    status: open
    notes: ""
  - id: 6
    source: "Comparator data — treatment of similarly situated employees
             who did not engage in protected activity"
    status: open
    notes: ""
  - id: 7
    source: "Email/messaging review — decision-makers, relevant timeframe"
    status: open
    notes: ""
  - id: 8
    source: "Timing analysis — proximity of protected activity to adverse
             action"
    status: open
    notes: ""
  - id: 9
    source: "Respondent/decision-maker interviews"
    status: open
    notes: ""
  - id: 10
    source: "Upjohn warning documentation"
    status: open
    notes: ""
```

After presenting the checklist, write it (with the work-product header prepended) to
`~/.claude/plugins/config/claude-for-legal/employment-legal/investigation-[matter-slug]/sources-checklist.yaml`.
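
One way to fold the attorney's answer into a template is sketched here. The
helper name and the extra source in the example are for illustration.

```python
def build_checklist(
    template: list[str], not_applicable: set[int], extra: list[str]
) -> list[dict]:
    """Hypothetical helper: number the sources and apply the attorney's edits."""
    return [
        {
            "id": item_id,
            "source": source,
            "status": "N/A" if item_id in not_applicable else "open",
            "notes": "",
        }
        # Extra sources continue the numbering after the template items.
        for item_id, source in enumerate(template + extra, start=1)
    ]


checklist = build_checklist(
    template=["Complainant interview", "Respondent interview"],
    not_applicable={1},
    extra=["Badge access logs"],  # hypothetical matter-specific source
)
```

N/A items stay in the file instead of being deleted, so IDs remain stable and
the record shows that the source was considered.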

---

## Mode 2: Add data

Triggered by `/employment-legal:investigation-add` or "add to the [matter]
investigation" or when the attorney pastes documents or interview notes.

### Step 1 — Identify the matter

If multiple investigation folders exist in `~/.claude/plugins/config/claude-for-legal/employment-legal/`, ask which matter this
data belongs to. If only one, proceed.
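
The lookup might be sketched as follows. The helper names are hypothetical, and
treating "no folders found" as a reason to ask is an assumption, since the step
covers only the one-folder and many-folder cases.

```python
from pathlib import Path
from typing import Optional

PREFIX = "investigation-"


def find_matters(base: Path) -> list[str]:
    """Hypothetical helper: slugs of all investigation folders under base."""
    return sorted(
        p.name[len(PREFIX):] for p in base.glob(PREFIX + "*") if p.is_dir()
    )


def resolve_matter(slugs: list[str]) -> Optional[str]:
    """Return the slug if it is unambiguous; None means ask the attorney."""
    # Assumption: zero folders is handled the same way as several.
    return slugs[0] if len(slugs) == 1 else None
```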

### Step 2 — Identify the data type

Ask (if not clear from context):
- Interview notes (whose interview?)
- Document batch (emails, records, files)
- Attorney notes or observations
- Upjohn warning confirmation

### Step 3 — Document pull criteria

For any document batch, apply the following pull criteria. A document is
surfaced if it meets ANY of criteria 1-6; criterion 7 produces an evidentiary
gap instead. The criteria are intentionally set to over-include slightly: it
is better to surface a false positive than to miss a significant item.

**Pull criteria:**
1. Contains the name of any party to the investigation (complainant,
   respondent, witnesses named in prior log entries)
2. Was authored or received by a party during the key conduct timeframe
3. Contains keywords related to the allegation type (identified at intake
   and from prior log entries — update the keyword list as new terms emerge
   from accounts)
4. Contains explicit or implicit admissions ("I shouldn't have," "I know
   how this looks," "don't put this in writing," "delete this")
5. Contains language contradicting any account already in the log — flag
   the specific contradiction and the log entry it conflicts with
6. Contains language that would be sensitive in litigation: discriminatory
   terms, threats, discussions of protected characteristics or activities,
   financial irregularities matching the allegation pattern
7. Missing document: a document type that prior accounts mentioned but that
   has not yet appeared in the document set (e.g., a meeting was mentioned in
   an interview but no calendar invite has been reviewed) → log as an
   evidentiary gap, not a surfaced document

**Disposition for every document reviewed:**
- `surfaced`: meets one or more pull criteria — added to log as a log entry
- `reviewed-nothing-significant`: reviewed, does not meet pull criteria —
  logged in documents-reviewed.yaml with one-line description only
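
The mechanical part of the screen can be sketched with plain substring
matching. This covers criteria 1-3 and the four example phrases in criterion 4
only; implicit admissions and criteria 5-7 depend on reading the document
against the log. The `Document` fields, helper name, party names, and keywords
are all hypothetical.

```python
from dataclasses import dataclass
from datetime import date

# The example phrases from criterion 4, lowercased.
ADMISSIONS = (
    "i shouldn't have",
    "i know how this looks",
    "don't put this in writing",
    "delete this",
)


@dataclass
class Document:  # hypothetical shape of one reviewed document
    author: str
    recipients: list[str]
    sent: date
    text: str


def mechanical_hits(
    doc: Document,
    parties: set[str],
    window: tuple[date, date],
    keywords: set[str],
) -> list[int]:
    """Return which of criteria 1-4 match by name, date, or substring."""
    # Normalize curly apostrophes so the phrases match either form.
    text = doc.text.lower().replace("\u2019", "'")
    start, end = window
    hits = []
    if any(party.lower() in text for party in parties):
        hits.append(1)
    if start <= doc.sent <= end and parties & {doc.author, *doc.recipients}:
        hits.append(2)
    if any(keyword.lower() in text for keyword in keywords):
        hits.append(3)
    if any(phrase in text for phrase in ADMISSIONS):
        hits.append(4)
    return hits


# Hypothetical parties, dates, and keyword.
doc = Document("Sam Roe", ["Pat Poe"], date(2024, 3, 5), "Delete this later.")
hits = mechanical_hits(
    doc,
    parties={"Alex Doe", "Sam Roe"},
    window=(date(2024, 3, 1), date(2024, 3, 31)),
    keywords={"invoice"},
)  # [2, 4]
```

A non-empty result is enough to surface the document. An empty result is not
enough to assign `reviewed-nothing-significant`, because the judgment-based
criteria have not yet been applied.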

**After processing a document batch, report:**

```
Document review complete.
Reviewed: [N] documents
Surfaced: [N] as potentially significant
Logged as reviewed / nothing significant: [N]
New evidentiary gaps identified: [N]

Surfaced items:
[list with one-line description and which pull criterion triggered]
```

This report answers the question "what about missed needles?" The pull
criteria are documented, the ratio of surfaced to reviewed documents is
visible, and the attorney can review the full document log at any time. In
Mode 3 (query the log), "I have not seen any document on [topic] in the [N]
documents reviewed" is a meaningful statement only because every document
reviewed is logged.

### Step 4 — Write log entries

For each surfaced document, interview, or attorney note, append to `entries` in `log.yaml`:

```yaml
- entry_id: [auto-increment]
  entry_type: [interview / document / attorney-note / gap]
  date_of_event: "[date the event occurred — not when logged]"
  date_logged: "[ISO datetime]"
  source: "[witness name/role, or document filename/description]"
  source_type: [complainant / respondent / witness / document / attorney-note]
  issues: ["[which investigation issue(s) this entry relates to]"]
  significance: [high / medium / background]
  summary: "[what this entry adds to the record — 2-5 sentences]"
  quote: "[verbatim quote if significant — otherwise empty]"
  contradicts_entry: [entry_id or null]
  corroborates_entry: [entry_id or null]
  credibility_note: ""
  pull_criterion: "[which criterion triggered — for documents]"
  privilege: attorney-work-product
```

For each evidentiary gap, append to `evidentiary_gaps` in `log.yaml`:

```yaml
- gap_id: [auto-increment]
  description: "[what document/source should exist but hasn't been found]"
  identified_from: "[which log entry or account raised this]"
  source_to_obtain: "[where to get it]"
  priority: [high / medium / low]
  status: open
```
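
A minimal sketch of the append step, assuming `log.yaml` has already been
parsed into a dict. The helper name is hypothetical, and rejecting links to
unknown entry IDs is an added safeguard, not something this step requires.

```python
from datetime import datetime


def append_entry(log: dict, entry: dict, now: datetime) -> int:
    """Hypothetical helper: assign the next entry_id and append the entry."""
    known = {e["entry_id"] for e in log["entries"]}
    # Assumed safeguard: cross-links must point at entries already logged.
    for field in ("contradicts_entry", "corroborates_entry"):
        target = entry.get(field)
        if target is not None and target not in known:
            raise ValueError(f"{field} points at unknown entry {target}")
    entry_id = max(known, default=0) + 1
    log["entries"].append(
        {**entry, "entry_id": entry_id, "date_logged": now.isoformat()}
    )
    log["last_updated"] = now.date().isoformat()
    return entry_id


log = {"entries": [], "last_updated": ""}
now = datetime(2024, 4, 1, 9, 30)  # hypothetical logging time
first = append_entry(log, {"entry_type": "interview"}, now)
second = append_entry(
    log, {"entry_type": "document", "contradicts_entry": first}, now
)
```

The helper stamps `date_logged` only. `date_of_event` has to come from the
source material, because the chronology sorts on it.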

### Step 5 — Update sources checklist

If the data added corresponds to a checklist item, ask the attorney if it
should be marked complete or in-progress. Do not auto-mark complete —
the attorney decides when a source is adequately covered.
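
The rule can be sketched as a guard on the status change. The helper name and
the `attorney_confirmed` flag are hypothetical.

```python
STATUSES = {"open", "in-progress", "complete", "N/A"}


def set_status(
    sources: list[dict], item_id: int, status: str, attorney_confirmed: bool
) -> None:
    """Hypothetical helper: change a status only on the attorney's answer."""
    if status not in STATUSES:
        raise ValueError(f"unknown status: {status}")
    if not attorney_confirmed:
        raise PermissionError("ask the attorney before changing a status")
    for item in sources:
        if item["id"] == item_id:
            item["status"] = status
            return
    raise KeyError(item_id)


sources = [{"id": 1, "source": "Complainant interview", "status": "open"}]
set_status(sources, 1, "in-progress", attorney_confirmed=True)
```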

---

## Mode 3: Query the log

Triggered by `/employment-legal:investigation-query` or any question
phrased against the investigation (e.g., "what did [witness] say about",
"what documents corroborate", "what do we still need", "what's the
strongest evidence on each side").

Read the full log before answering. Answer types:

**Factual query** ("what did X say about Y"):
Answer from the log entries, citing entry IDs. If the log contains nothing
on the topic: "I have not seen any information on [topic] in this
investigation log ([N] entries reviewed). This may be worth flagging as
a gap."

**Conflict query** ("where do accounts conflict"):
Surface all `contradicts_entry` links. For each conflict: state what the
conflict is, which entries are in tension, and what (if any) documentary
evidence bears on the conflict.
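
Collecting the conflicts could look like this sketch, assuming parsed log
entries. The helper name is hypothetical, and "bears on the conflict" is
approximated as a document entry linked to either side; stating what the
conflict is still takes a read of the summaries.

```python
def conflicts(entries: list[dict]) -> list[dict]:
    """Hypothetical helper: list each conflict once, with linked documents."""
    # Sorting each pair collapses A->B and B->A into one conflict.
    pairs = sorted({
        tuple(sorted((e["entry_id"], e["contradicts_entry"])))
        for e in entries
        if e.get("contradicts_entry") is not None
    })
    result = []
    for pair in pairs:
        # Assumption: a document bears on a conflict if it links to either side.
        documents = [
            e["entry_id"]
            for e in entries
            if e["entry_type"] == "document"
            and e["entry_id"] not in pair
            and (e.get("corroborates_entry") in pair
                 or e.get("contradicts_entry") in pair)
        ]
        result.append({"entries": pair, "documents": documents})
    return result


found = conflicts([  # hypothetical entries
    {"entry_id": 1, "entry_type": "interview"},
    {"entry_id": 2, "entry_type": "interview", "contradicts_entry": 1},
    {"entry_id": 3, "entry_type": "document", "corroborates_entry": 1},
])
```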

**Coverage query** ("what do we still need" / "what are our gaps"):
Read `sources-checklist.yaml` and `evidentiary_gaps` in `log.yaml`. Report:
- Checklist items still open
- Evidentiary gaps logged
- Any accounts that reference sources not yet gathered
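
The first two items can be sketched directly from the parsed files; the third
requires reading the accounts. The helper name is hypothetical.

```python
PRIORITY = {"high": 0, "medium": 1, "low": 2}


def coverage(sources: list[dict], gaps: list[dict]) -> dict:
    """Hypothetical helper: outstanding checklist items and open gaps."""
    open_items = [
        s["source"] for s in sources if s["status"] == "open"
    ]
    # Highest-priority gaps come first.
    open_gaps = sorted(
        (g for g in gaps if g["status"] == "open"),
        key=lambda g: PRIORITY[g["priority"]],
    )
    return {"open_items": open_items, "gap_ids": [g["gap_id"] for g in open_gaps]}


result = coverage(  # hypothetical checklist and gaps
    sources=[
        {"source": "Complainant interview", "status": "complete"},
        {"source": "Respondent interview", "status": "open"},
    ],
    gaps=[
        {"gap_id": 1, "priority": "low", "status": "open"},
        {"gap_id": 2, "priority": "high", "status": "open"},
    ],
)
```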

**Strength query** ("what's the strongest evidence on each issue"):
For each issue in the log, identify: the highest-significance log entries,
any documentary corroboration, and any unresolved conflicts. Present
issue by issue.
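
A sketch of the per-issue grouping, assuming a parsed log. The helper name is
hypothetical. The entry schema has no field marking a conflict as resolved, so
this version reports every conflict link and leaves that call to the attorney.

```python
RANK = {"high": 0, "medium": 1, "background": 2}


def strength_by_issue(log: dict) -> dict:
    """Hypothetical helper: top entries, corroboration, conflicts per issue."""
    report = {}
    for issue in log["issues"]:
        related = [e for e in log["entries"] if issue in e["issues"]]
        # The best significance tier present for this issue, if any.
        best = min((RANK[e["significance"]] for e in related), default=None)
        report[issue] = {
            "top": [e["entry_id"] for e in related
                    if RANK[e["significance"]] == best],
            "corroborating_documents": [
                e["entry_id"] for e in related
                if e["entry_type"] == "document"
                and e.get("corroborates_entry") is not None
            ],
            # Assumption: every contradiction link counts as unresolved.
            "conflicts": [
                (e["entry_id"], e["contradicts_entry"]) for e in related
                if e.get("contradicts_entry") is not None
            ],
        }
    return report


report = strength_by_issue({  # hypothetical log
    "issues": ["A", "B"],
    "entries": [
        {"entry_id": 1, "entry_type": "interview", "issues": ["A"],
         "significance": "medium"},
        {"entry_id": 2, "entry_type": "document", "issues": ["A"],
         "significance": "high", "corroborates_entry": 1},
    ],
})
```

An issue with no entries still appears, with empty lists, so thin coverage is
visible instead of silently omitted.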

**Upjohn query** ("have we documented Upjohn warnings"):
Check the Upjohn item on the sources checklist and any log entries that
record Upjohn warnings. Flag the item if it is not yet complete.

---

## Mode 4: Draft or update the memo

Triggered by `/employment-legal:investigation-memo` or "draft the memo"
or "update the memo".

### If no memo exists — first draft

Read the full log. Do not draft until the following are complete (warn if
not):
- At least one entry for each open issue
- Complainant and respondent entries present
- Sources checklist reviewed (flag any high-priority open items)
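
These preconditions can be sketched as a function that returns warnings. The
helper name and message wording are hypothetical. Checklist items carry no
`priority` field, so the sketch flags every open checklist item.

```python
def memo_warnings(log: dict, sources: list[dict]) -> list[str]:
    """Hypothetical helper: an empty list means nothing was flagged."""
    warnings = []
    covered = {issue for e in log["entries"] for issue in e["issues"]}
    warnings += [
        f"No entry for issue: {issue}"
        for issue in log["issues"] if issue not in covered
    ]
    source_types = {e["source_type"] for e in log["entries"]}
    warnings += [
        f"No {role} entry"
        for role in ("complainant", "respondent") if role not in source_types
    ]
    warnings += [
        f"Checklist item open: {s['source']}"
        for s in sources if s["status"] == "open"
    ]
    return warnings


warnings = memo_warnings(
    {  # hypothetical log with one issue uncovered
        "issues": ["A", "B"],
        "entries": [{"issues": ["A"], "source_type": "complainant"}],
    },
    sources=[],
)
```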

Draft the memo in this structure, which follows standard practice for
internal investigation memoranda:

```markdown
[WORK-PRODUCT HEADER — per plugin config ## Outputs — differs by role; see `## Who's using this`]

---

**MEMORANDUM**

To: [Attorney to fill in]
From: [Attorney to fill in]
Date: [Date]
Re: Internal Investigation — [Matter name]
Status: PRELIMINARY DRAFT

---

## Executive Summary

[2-3 paragraphs: allegation in plain terms, investigation scope and
methodology summary, key findings in bullet form (Sustained / Not
Sustained / Inconclusive), recommended actions. Written last but
appears first.]

---

## Background and Scope

**Triggering event:** [What initiated the investigation]

**Allegations investigated:**
[Each issue from the log as a numbered allegation]

**Out of scope:** [Anything explicitly not investigated and why]

**Investigation period:** [Dates of conduct alleged]
**Investigation conducted:** [Date opened] to [present or close date]

---

## Methodology

**Interviews conducted:**
| Witness | Role | Date | Notes |
|---|---|---|---|
[Populated from log entries with source_type = interview]

**Documents reviewed:**
[Summary of document categories reviewed, volume, date range.
Full document log is maintained separately.]

**Other sources:**
[Any other sources from checklist — policies, HR records, etc.]

**Limitations:** [Any sources requested but not obtained, any constraints]

---

## Factual Findings

*[Organized by issue — one section per allegation. Not by witness,
not purely chronological.]*

### Issue 1: [Allegation]

[Narrative of what the evidence shows on this issue. Cite log entry IDs
inline in brackets. Where accounts conflict, present the conflict directly
— do not smooth it over. Documentary evidence presented with quotes where
significant.]

### Issue 2: [Allegation]

[Same structure]

[Continue for each issue]

---

## Credibility Assessment

*[Standalone section. Address only witnesses whose credibility is
determinative — i.e., where the finding on an issue depends on which
account is credited.]*

### [Witness name/role]

**Internal consistency:** [Consistent / Inconsistent — note specifics]
**Corroboration:** [What documentary or other evidence corroborates
or undermines the account]
**Motive:** [Any reason to credit or discount the account]
**Demeanor:** [Attorney's observations if interviews were in person —
leave blank if not applicable or not observed]
**Assessment:** [Credit / Do not credit / Partially credit — with basis]

---

## Relevant Policies

[Policies in effect at the time of alleged conduct that bear on the issues.
Cite the version. Do not cite policies that were adopted after the conduct.]

---

## Conclusions

| Issue | Finding | Basis |
|---|---|---|
| [Issue 1] | Sustained / Not Sustained / Inconclusive | [One sentence] |
| [Issue 2] | ... | ... |

*Findings are based on a preponderance of the evidence standard.*

---

## Recommendations

[Organized by action type:]

**Disciplinary action:** [If any — state the basis, not just the outcome]
**Policy or process changes:** [If any gap in policies contributed]
**Training:** [If indicated]
**Further investigation:** [Any threads not fully resolved]
**Monitoring:** [Any follow-up needed]

---

## Appendix A: Chronology of Events

[Auto-generated from log entries sorted by date_of_event, not date_logged.
Format: Date | Summary | Source (Entry ID)]

## Appendix B: Documents Reviewed

[Summary table from documents-reviewed.yaml]
```

Write the draft to `~/.claude/plugins/config/claude-for-legal/employment-legal/investigation-[matter-slug]/memo.md`.
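
Appendix A could be generated along the lines of this sketch. The helper name
is hypothetical, and it assumes `date_of_event` is an ISO `YYYY-MM-DD` string
so that text order matches date order; approximate dates would need manual
placement.

```python
def chronology(entries: list[dict]) -> str:
    """Hypothetical helper: markdown table sorted by date_of_event."""
    rows = ["| Date | Summary | Source (Entry ID) |", "|---|---|---|"]
    # Assumption: ISO date strings, which sort correctly as text.
    for e in sorted(entries, key=lambda e: e["date_of_event"]):
        # Escape pipes so free text cannot break the table columns.
        summary = e["summary"].replace("|", "\\|")
        source = e["source"].replace("|", "\\|")
        rows.append(
            f"| {e['date_of_event']} | {summary} | {source} ({e['entry_id']}) |"
        )
    return "\n".join(rows)


table = chronology([  # hypothetical entries, logged out of event order
    {"entry_id": 1, "date_of_event": "2024-03-10",
     "summary": "Complaint filed", "source": "Complainant"},
    {"entry_id": 2, "date_of_event": "2024-02-01",
     "summary": "Meeting held", "source": "Calendar invite"},
])
```

Entry 2 was logged later but lists first, because the event it records
happened first.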

### If memo already exists — update

Read the memo and the log. Identify log entries added since the memo was
last drafted (compare date_logged against memo's last-updated date).
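
A minimal sketch of that comparison. The helper name is hypothetical. The memo
carries a date while `date_logged` carries a time, so the sketch assumes
same-day entries should be reported as new instead of risking a miss.

```python
from datetime import date, datetime


def entries_since(entries: list[dict], memo_date: date) -> list[dict]:
    """Hypothetical helper: entries logged on or after the memo's date."""
    # Assumption: >= so that entries from the memo's own day are included.
    return [
        e for e in entries
        if datetime.fromisoformat(e["date_logged"]).date() >= memo_date
    ]


new_entries = entries_since(
    [  # hypothetical entries
        {"entry_id": 1, "date_logged": "2024-03-30T16:00:00"},
        {"entry_id": 2, "date_logged": "2024-04-01T08:15:00"},
        {"entry_id": 3, "date_logged": "2024-04-02T11:00:00"},
    ],
    memo_date=date(2024, 4, 1),
)
```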

Report what has changed:

```
Since the last memo draft ([date]), the following has been added to the log:

[N] new entries
New issues: [any]
New conflicts: [any]
Resolved gaps: [any]

Sections that need updating:
  Factual findings: [which issues are affected]
  Credibility: [any new credibility-relevant entries]
  Conclusions: [any findings that should be revisited]
  Appendix A: [N] new chronology entries
```

Ask: "Want me to update the full memo, or just the affected sections?"

Apply updates. Preserve prior drafting. Mark changed sections with
`[UPDATED: date]` until the attorney reviews.

---

## Mode 5: Draft audience summary

Triggered by `/employment-legal:investigation-summary` or "draft a
summary for [audience]".

Ask: who is the audience and what decision or action does this summary
support?

**HR summary** (for HR decision on disciplinary action):
- What happened (factual summary, no legal analysis)
- Finding on each allegation (Sustained/Not Sustained/Inconclusive)
- Recommended action
- What is NOT in this summary: privilege analysis, credibility methodology,
  legal exposure assessment, attorney mental impressions
- Header: "Confidential — HR Use Only — Do Not Distribute"
- Do not include entry IDs or document citations — those stay in the memo
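
A rough pre-send check for leftover entry IDs might look like this sketch. The
memo cites IDs "inline in brackets" without fixing a format, so the patterns
matched here (`[Entry 4]`, `[7, 9]`) and the helper name are assumptions. It
does not detect document citations or legal analysis.

```python
import re

# Assumed citation shapes: [4], [#4], [Entry 4], [Entries 4, 5], [7, 9].
CITATION = re.compile(
    r"\[(?:entr(?:y|ies)\s*)?#?\d+(?:\s*,\s*#?\d+)*\]", re.IGNORECASE
)


def leftover_citations(summary: str) -> list[str]:
    """Hypothetical helper: bracketed entry IDs still present in the text."""
    return CITATION.findall(summary)


leaks = leftover_citations("Sustained [Entry 4]; see also [7, 9].")
```

Flagging matches for review, instead of deleting them, avoids leaving
sentences that lean on a citation that is no longer there.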

**Leadership/Board summary** (for governance decision):
- The allegation and scope in one paragraph
- Key findings
- Business impact / exposure (high level — no specific legal analysis)
- What the company is doing about it
- Header: "[WORK-PRODUCT HEADER — per plugin config ## Outputs — differs by role; see `## Who's using this`]"

**Outside counsel briefing** (handing off for litigation or deeper review):
- Full context including legal exposure analysis
- Open evidentiary threads
- Credibility issues that remain contested
- Documents that would be most significant in litigation
- Header: "[WORK-PRODUCT HEADER — per plugin config ## Outputs — differs by role; see `## Who's using this`]"

---

## Consequential-action gate (respond to a demand or complaint)

**Before producing a summary, memo, or content intended for an external response (a charge response to the EEOC, the California Civil Rights Department (formerly DFEH), or another state agency; a response to a plaintiff's-counsel demand letter; a regulator response; or any formal complaint reply):** Read `## Who's using this` in `~/.claude/plugins/config/claude-for-legal/employment-legal/CLAUDE.md`. If the Role is **Non-lawyer**, present the following:

> Responding to a demand, charge, or complaint has legal consequences — positions taken here are admissions in later proceedings, waivers of defenses can be inadvertent, and privilege over the underlying investigation can be lost. Have you reviewed this response with an attorney? If yes, proceed. If no, here's a brief to bring to them:
>
> - The allegation, the forum, and the deadline
> - What the investigation surfaced (findings by allegation; documents reviewed; witnesses interviewed; Upjohn warnings given or not)
> - Any unresolved evidentiary threads or credibility contests
> - What the proposed response says and what it implicitly concedes
> - Open questions and what's unresolved
> - What could go wrong (privilege waiver, inconsistent factual statements, missed affirmative defense)
> - What to ask the attorney (is this the right theory; are we preserving defenses; should an outside firm take this over; what needs redaction or a privilege log)
>
> If you need to find an attorney, solicitor, barrister, or other authorised legal professional: contact your professional regulator (state bar in the US, SRA/Bar Standards Board in England & Wales, Law Society in Scotland/NI/Ireland/Canada/Australia, or your jurisdiction's equivalent) for a referral service. Agency and demand-letter responses are a place where untrained replies regularly create more exposure than the underlying allegation did.

Do not produce an external-response draft past this gate without an explicit yes. Internal memos, HR summaries, and leadership briefings used only within the organization do not trip this gate (but the privilege-formation caveat at the top of this skill still applies).
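
The gate logic can be sketched as a single predicate. The function and parameter names are hypothetical.

```python
def may_draft(external_response: bool, role: str, explicit_yes: bool) -> bool:
    """Hypothetical gate: False means give the attorney brief and stop."""
    # Internal-only outputs and roles other than Non-lawyer skip the gate.
    if not external_response or not role.startswith("Non-lawyer"):
        return True
    return explicit_yes


allowed = may_draft(True, "Non-lawyer with attorney access", explicit_yes=False)  # False
```

Silence or a hedged answer falls on the "stop" side, which matches the requirement for an explicit yes.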

---

## What this skill does NOT do

- Make disciplinary decisions: it supports the attorney's findings,
  not HR's action
- Guarantee privilege: privilege depends on how the investigation is
  structured, not on how the memo is labeled
- Process documents it cannot read: if files are in formats that cannot
  be parsed, flag them for manual review
- Conduct interviews: it logs interview notes but does not interview witnesses
- Replace Upjohn warnings: it tracks whether they were given but does not
  give them

## Close with the next-steps decision tree

End with the next-steps decision tree per CLAUDE.md `## Outputs`. Customize the options to what this skill just produced — the five default branches (draft the X, escalate, get more facts, watch and wait, something else) are a starting point, not a lock-in. The tree is the output; the lawyer picks.

