---
name: international-expansion
description: >
  Reference: implementation-planning framework for international hiring — EOR
  vs. entity decision framing, cross-functional triggers for tax/finance/HR,
  structured outside-counsel briefing requests, and a persistent gap tracker.
  Loaded by /expansion-kickoff and /expansion-update; not invoked directly.
user-invocable: false
---

# International Expansion Skill

## Matter context

Check `## Matter workspaces` in the practice-level CLAUDE.md. If `Enabled` is `✗` (the default for in-house users), skip the rest of this paragraph: skills use practice-level context and the matter machinery is invisible. If it is enabled and there is no active matter, ask: "Which matter is this for? Run `/employment-legal:matter-workspace switch <slug>` or say `practice-level`." Load the active matter's `matter.md` for matter-specific context and overrides. Write outputs to the matter folder at `~/.claude/plugins/config/claude-for-legal/employment-legal/matters/<matter-slug>/`. Never read another matter's files unless `Cross-matter context` is `on`.
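
The routing rules above can be sketched as two small checks. This is a minimal sketch, not plugin code: the names `output_dir` and `may_read` are hypothetical. Outside a matter, `output_dir` returns the folder where Step 5 writes the tracker.

```python
from pathlib import PurePosixPath
from typing import Optional

BASE = PurePosixPath("~/.claude/plugins/config/claude-for-legal/employment-legal")


def output_dir(enabled: bool, active_matter: Optional[str]) -> Optional[PurePosixPath]:
    """Hypothetical helper: return the output folder, or None if the user must be asked."""
    if not enabled or active_matter == "practice-level":
        return BASE  # Step 5 writes the tracker in this folder
    if active_matter is None:
        return None  # workspaces are on but no matter is active, so ask first
    return BASE / "matters" / active_matter


def may_read(active_matter: str, target_matter: str, cross_matter_context: bool) -> bool:
    """Hypothetical helper: other matters are readable only with cross-matter context on."""
    return target_matter == active_matter or cross_matter_context
```

Returning `None` instead of a default folder keeps the "ask the user" case explicit, so nothing is written to the wrong matter by accident.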

---

## Purpose

International hiring gets handled sloppily at scaleups because nobody owns
the full picture. Legal knows the employment-law questions but not the
permanent-establishment (PE) risk questions. Finance knows the cost model but
not the employee-representation triggers. HR knows the comp benchmarks but not
the Day 1 compliance requirements.

This skill doesn't replace any of those functions. It maps the terrain, drafts
the right questions for each stakeholder, produces a briefing request that
walks outside counsel through the country-specific issues, and creates a
tracker that keeps the project moving across sessions.

This skill assumes expansion is decided. It is not a "should we expand?"
framework.

This skill does not contain country-specific employment law. The substantive
rules change frequently and vary by role, headcount, and industry — the skill
routes every country through an outside-counsel briefing rather than relying
on a stored reference table.

## Load context

Read `~/.claude/plugins/config/claude-for-legal/employment-legal/CLAUDE.md` for the jurisdictional footprint, the escalation table, and any existing
expansion notes.

## Output header

Prepend the work-product header from `~/.claude/plugins/config/claude-for-legal/employment-legal/CLAUDE.md` → `## Outputs` (it differs by user role — see `## Who's using this`).

## Workflow

### Step 1 — Information gathering

Ask all of the following in a single block:

> Before I build the expansion plan I need to understand the shape of this
> expansion. Please answer what you can — gaps in the answers are themselves
> useful data:
>
> **The expansion**
> - Which country?
> - What roles are you hiring? (Job function matters — a sales rep closing
>   deals creates different legal exposure than an engineer writing code)
> - How many hires are planned in the next 12 months?
> - When do you need the first person to start?
>
> **Current state**
> - Do you already have a legal entity in this country?
> - Have you used an EOR provider before? Are you already considering one?
> - Has tax or finance been looped in yet?
> - Do you have outside employment counsel in this country?
>
> **Strategic context**
> - Is this a long-term strategic commitment (building a real team) or
>   testing the market (one or two hires, see how it goes)?
> - Who is the executive sponsor making the structure decision?

Wait for responses before proceeding.

### Step 2 — EOR vs. entity framing

Do not make this decision. Frame it with enough precision that the CFO and
tax counsel can make it.

Work through the following factors against the intake answers and produce a
structured framing document:

**The core trade-off:**

| Factor | Points toward EOR | Points toward entity |
|---|---|---|
| Headcount in 12 months | Fewer hires | More hires |
| Timeline to first hire | Short runway | Longer runway available |
| Strategic commitment | Testing the market | Long-term presence |
| Cost sensitivity | EOR markup acceptable | Scale makes entity more efficient |
| Control needs | Low: the EOR handles local HR | High: want a direct employer relationship |
| IP sensitivity | Lower | Higher: IP ownership is cleaner through your own entity |

Specific headcount break-even points, EOR markup ranges, setup costs, and
timelines vary by country and provider — do not hardcode them. Route those
questions to tax/finance and the EOR provider.

**PE risk flag (route to tax counsel):**
If the roles include sales, business development, account management, or
anyone with authority to negotiate or sign contracts on behalf of the company,
flag this explicitly:

> PE Risk: [Role type] may create a taxable permanent establishment in
> [country] even before a legal entity exists. This is a tax question, not
> an employment question. Tax counsel must assess before the first hire.
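
The trigger for this flag is mechanical enough to sketch. The `Role` fields and the `pe_flags` name below are hypothetical, and the sketch assumes the intake answers have already been reduced to a job function plus a yes/no on contract authority. It only decides whether to raise the flag; whether a PE exists remains a question for tax counsel.

```python
from dataclasses import dataclass

# Functions named in Step 2 as triggering the flag.
PE_RISK_FUNCTIONS = {"sales", "business development", "account management"}


@dataclass
class Role:
    """Hypothetical shape for one role from the intake answers."""
    title: str
    function: str
    can_negotiate_or_sign: bool


def pe_flags(roles: list, country: str) -> list:
    """Hypothetical helper: return one flag per role that tax counsel must assess."""
    flags = []
    for role in roles:
        risky_function = role.function.strip().lower() in PE_RISK_FUNCTIONS
        # Contract authority triggers the flag regardless of job function.
        if risky_function or role.can_negotiate_or_sign:
            flags.append(
                f"PE Risk: {role.title} may create a taxable permanent "
                f"establishment in {country} even before a legal entity exists."
            )
    return flags
```

An empty result does not mean there is no PE risk, since Step 3 requires tax counsel before the first hire in every case.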

**Produce the questions for the CFO and tax counsel:**

> Questions for your CFO and tax counsel:
> - At [N] hires over 12 months, at what headcount does entity setup become
>   more cost-effective than EOR (accounting for EOR markup, setup costs,
>   and ongoing compliance burden)?
> - [If PE-risk roles:] Do these role types create a taxable permanent
>   establishment in [country]? If yes, does that change the entity timeline?
> - If we start with EOR and convert to entity later, what are the transition
>   risks for the employees already on the EOR?
> - Who is our preferred EOR provider for this country, and have we vetted
>   their local compliance track record?
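
The break-even question has a simple arithmetic shape, which can help when asking finance for the right inputs. The sketch below is a deliberately simplified cost model, not the CFO's analysis: every parameter name is hypothetical, salaries and statutory contributions are assumed equal under both structures (so they cancel), and all hires are assumed to be employed for the whole horizon. No figures are built in.

```python
import math
from typing import Optional


def break_even_headcount(
    setup_cost: float,            # one-time entity setup cost
    entity_fixed_monthly: float,  # ongoing entity compliance cost per month
    entity_per_head: float,       # entity admin cost per employee per month
    eor_per_head: float,          # EOR markup per employee per month
    months: int,                  # planning horizon
) -> Optional[int]:
    """Hypothetical model: smallest headcount at which the entity costs no more than EOR."""
    # Assumption: everyone is employed for the full horizon.
    saving_per_head = months * (eor_per_head - entity_per_head)
    if saving_per_head <= 0:
        return None  # no per-head saving, so added headcount never offsets fixed costs
    fixed_total = setup_cost + months * entity_fixed_monthly
    return max(1, math.ceil(fixed_total / saving_per_head))
```

The result moves with `months`, because a longer horizon spreads the setup cost over more savings. That is one reason the strategic-commitment answer from Step 1 matters to the CFO.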

### Step 3 — Cross-functional triggers

For each function that needs to be looped in, state what it needs to do and
the specific questions legal should ask it. Do not just say "loop in
finance." Draft the ask.

**Tax counsel** (always required before first hire)

What they need to do: PE risk analysis, determine whether entity is required
for tax purposes, advise on equity tax treatment in this jurisdiction.

Questions legal should ask:
- Does hiring a [role type] in [country] create a permanent establishment or
  taxable nexus before we have an entity?
- What is our exposure window if we start hiring before the PE question is
  resolved?
- How are our equity awards (RSUs/options) taxed in [country]? Do we need
  local tax counsel to advise employees at grant and vesting?
- If we set up an entity, what intercompany services agreement is needed
  between the subsidiary and the US parent?

**Finance / Payroll** (required before first paycheck)

What they need to do: identify local payroll provider (or confirm EOR handles
it), budget mandatory employer contributions, set up local banking if entity.

Questions legal should ask:
- Have we identified a local payroll provider? (If EOR: confirm that the EOR
  handles payroll, including local social contributions.)
- What are the mandatory employer contributions in [country] — pension,
  social insurance, healthcare — and are these budgeted in the comp model?
- How will equity grants be administered for employees in [country]? Has
  anyone modeled the employer-side tax withholding obligations at vesting?

**HR / Total Rewards** (required before offer is made)

What they need to do: benefits benchmarking, comp benchmarking against local
market, confirm mandatory vs. supplemental benefits.

Questions legal should ask:
- Which benefits are legally mandatory in [country], and which are
  market-standard? (We do not want to accidentally promise more than is
  required or offer less than the market does.)
- Is our standard equity package competitive in this market, or does local
  practice differ significantly?
- Who will be this person's day-to-day manager, and is that manager local or
  remote from HQ? (In some jurisdictions this affects the
  employee-representation analysis and the employment agreement terms.)

**Outside counsel** (required — do not skip)

What they need to do: research and advise on the local employment framework
for this role and headcount, review/draft local employment agreement, flag
any structural issues with the proposed arrangement.

The outside-counsel briefing request in Step 4 is the agenda for this
engagement. Send it at the start — do not ask piecemeal.
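
Tax, finance and HR each carry a deadline above, so the three of them can be read as gates on the hiring timeline. Outside counsel is also required, but its heading gives no deadline, so it is not a gate here. The sketch below assumes the order offer, first hire, first paycheck. The milestone labels and the `blockers` name are hypothetical; the function keys reuse the tracker categories from Step 5.

```python
# Assumed chronological order of milestones.
MILESTONES = ["offer", "first_hire", "first_paycheck"]

# Deadline for each function, taken from the Step 3 headings.
GATES = {
    "hr": "offer",
    "tax": "first_hire",
    "finance": "first_paycheck",
}


def blockers(milestone: str, cleared: set) -> list:
    """Hypothetical helper: functions due at or before `milestone` that are not cleared."""
    cutoff = MILESTONES.index(milestone)
    return [
        function
        for function, gate in GATES.items()
        if MILESTONES.index(gate) <= cutoff and function not in cleared
    ]
```

Earlier gates keep blocking later milestones until they are cleared. A more cautious team might move `tax` up to `offer` so the PE question is settled before anyone is committed.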

### Step 4 — Country-specific briefing request

Instead of a stored country reference table, this skill produces a structured
outside-counsel briefing request. Substantive local law (entity requirements,
statutory benefits and contributions, termination protections, notice periods,
employee-representation / works-council / collective-bargaining obligations,
mandatory leave, restrictive covenants, data protection, work authorization)
varies by country *and* by role and headcount *and* by industry, and changes
frequently. Treat every country as requiring verification; do not rely on the
skill's own knowledge.

Draft the briefing request below, tailored to the intake answers:

**Outside counsel briefing request — [Country]**

> We are planning to hire [N] employees in [Country] starting [date], in the
> following roles: [roles]. Target headcount over 12 months: [N]. Preferred
> structure (subject to your advice and tax counsel): [EOR / entity /
> undecided]. We need a briefing covering each of the following. Please
> answer as questions with cites to primary law, not as a reference table —
> we want to be able to track changes over time.
>
> 1. **Entity and engagement structure** — what are our options (direct
>    hire via entity, EOR, contractor) and what are the practical and legal
>    trade-offs for this headcount and these roles?
>
> 2. **Employment contract requirements** — what form is required or standard?
>    What must be included? What cannot be included or is unenforceable?
>    What language or translation requirements apply?
>
> 3. **Termination** — what are the notice requirements and severance
>    obligations? How difficult is termination in practice (protected-cause
>    standards, social-selection rules in RIFs, reasonable-notice common-law
>    exposure)? What documentation standard should we establish from day one?
>
> 4. **Mandatory benefits and employer contributions** — what must we provide
>    by law (pension, social insurance, healthcare, paid leave, bonuses)?
>    What are the current employer contribution rates we should budget?
>    Please cite the controlling statute and verify currency.
>
> 5. **Restrictive covenants** — are non-competes enforceable? Under what
>    conditions and with what compensation requirements? What confidentiality
>    and IP assignment language holds up?
>
> 6. **Employee representation** — are there works council, employee
>    representation, union, or collective bargaining requirements? At what
>    headcount do they trigger? What consultation or co-determination rights
>    apply? Are we covered by any sectoral collective agreement even if we
>    are not unionized?
>
> 7. **Data protection** — what obligations apply to employee data? Is there
>    a data transfer mechanism needed for employee data flowing to the US?
>
> 8. **Work authorization** — what permits or visas are required for foreign
>    nationals? What are the processing timelines?
>
> 9. **Industry-specific rules** — are there sector rules, awards, or
>    collective agreements that apply to our industry regardless of whether
>    we are unionized?
>
> 10. **Contractor/independent-contractor risk** — what is the country's test
>     for classification, and what are the deemed-employment or reclassification
>     risks for any contractor arrangements we may consider?
>
> 11. **Equity / incentive compensation** — any local tax, securities, or
>     employment-law rules that govern how we grant RSUs, options, or other
>     equity here?
>
> 12. **Day 1 compliance** — what must be in place before the first employee
>     starts? Registration requirements, notices, filings, posters?
>
> 13. **Top 2-3 things that surprise US companies hiring here for the first
>     time** — what do you wish clients had asked you earlier? What has
>     *changed recently* that a US team might not have caught?

Add this briefing request to the expansion tracker as a single open item:
owner = Outside Counsel, status = open, with the full briefing agenda in
the `questions` field. If the team has asked about this jurisdiction before,
still send the briefing; it then serves to check that the earlier advice is
still current rather than as a first contact.
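
As a rough sketch, that single open item maps onto the Step 5 tracker fields as follows. The `briefing_item` name and the wording of the `item` text are hypothetical, and the length check assumes one agenda entry per numbered topic in the request.

```python
from typing import Optional

BRIEFING_TOPICS = 13  # numbered topics in the briefing request


def briefing_item(item_id: int, country: str, agenda: list,
                  due: Optional[str] = None) -> dict:
    """Hypothetical helper: build the one tracker item that carries the briefing."""
    # Assumption: one agenda entry per topic, so a mismatch means a topic was dropped or split.
    if len(agenda) != BRIEFING_TOPICS:
        raise ValueError(f"expected {BRIEFING_TOPICS} topics, got {len(agenda)}")
    return {
        "id": item_id,
        "category": "outside-counsel",
        "item": f"Outside counsel briefing request for {country}",  # assumed wording
        "owner": "Outside Counsel",
        "status": "open",
        "due": due,
        "questions": list(agenda),  # copy, so later edits do not alter the caller's list
        "notes": "",
    }
```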

### Step 5 — Create the expansion tracker

Write a new file to `~/.claude/plugins/config/claude-for-legal/employment-legal/expansion-[country-slug].yaml` with all open items
identified in Steps 2-4. This file persists across sessions.
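
Later sessions can only find this file if the slug is derived the same way each time. One possible rule is sketched below; the function names are hypothetical, and stripping accents and turning punctuation into hyphens are assumptions that go beyond "lowercase-hyphenated".

```python
import re
import unicodedata

BASE = "~/.claude/plugins/config/claude-for-legal/employment-legal"


def country_slug(country: str) -> str:
    """Hypothetical helper: lowercase, hyphen-separated slug for a country name."""
    # Assumption: drop accents by decomposing characters and keeping only ASCII.
    ascii_name = unicodedata.normalize("NFKD", country).encode("ascii", "ignore").decode()
    # Collapse each run of non-alphanumeric characters into a single hyphen.
    return re.sub(r"[^a-z0-9]+", "-", ascii_name.lower()).strip("-")


def tracker_path(country: str) -> str:
    """Hypothetical helper: path of the tracker file for a country."""
    return f"{BASE}/expansion-{country_slug(country)}.yaml"
```

This assumes the country name is given in Latin script; aliases such as "UK" and "United Kingdom" would still produce two different files.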

Tracker file format:

```yaml
[WORK-PRODUCT HEADER — per plugin config ## Outputs — differs by role; see `## Who's using this`]
country: [Country name]
country_slug: [lowercase-hyphenated]
kickoff_date: [ISO date]
first_hire_target: [ISO date or "TBD"]
headcount_12mo: [N]
roles: [list]
strategic_commitment: [testing / long-term]
eor_or_entity: [EOR / entity / undecided]
outside_counsel_engaged: [true / false]
pe_risk_flagged: [true / false]
last_updated: [ISO date]

open_items:
  - id: 1
    category: [structure / tax / finance / hr / outside-counsel / compliance]
    item: "[what needs to happen]"
    owner: "[function or person]"
    status: [open / in-progress / done / blocked]
    due: [ISO date or null]
    questions:
      - "[specific question drafted in Steps 2-4]"
    notes: ""

  - id: 2
    [etc.]
```

Generate one open item per action identified across Steps 2-4. Do not collapse
multiple actions into one item: each item should be completable on its own and
attributable to a single owner. The Step 4 briefing request counts as one
action, so it stays a single item.
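
Because the tracker is edited across sessions, a light consistency check on `open_items` may be useful. This is a minimal sketch that assumes the YAML has already been loaded into a list of dictionaries; the `validate_items` name and the message wording are hypothetical, while the allowed values come from the tracker format.

```python
from datetime import date

CATEGORIES = ("structure", "tax", "finance", "hr", "outside-counsel", "compliance")
STATUSES = ("open", "in-progress", "done", "blocked")


def validate_items(items: list) -> list:
    """Hypothetical helper: return a list of problems, empty if all checks pass."""
    problems, seen_ids = [], []
    for entry in items:
        label = f"item {entry.get('id')}"
        if entry.get("id") in seen_ids:
            problems.append(f"{label}: duplicate id")
        seen_ids.append(entry.get("id"))
        if entry.get("category") not in CATEGORIES:
            problems.append(f"{label}: unknown category")
        if entry.get("status") not in STATUSES:
            problems.append(f"{label}: unknown status")
        owner = entry.get("owner")
        # A list of owners, or a blank one, breaks the single-owner rule.
        if not isinstance(owner, str) or not owner.strip():
            problems.append(f"{label}: needs a single owner")
        due = entry.get("due")
        # Assumption: the loader may return date objects or ISO strings; accept both.
        if due is not None and not isinstance(due, date):
            try:
                date.fromisoformat(due)
            except (TypeError, ValueError):
                problems.append(f"{label}: due is not an ISO date or null")
    return problems
```

The check cannot tell whether one item hides several actions; that still needs a read-through.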

### Step 6 — Output

> **Jurisdiction assumption.** This plan frames the expansion to the single country identified in intake. Local employment law, tax rules, employee-representation obligations, and data-protection requirements vary materially by country, region, industry, and headcount, and change frequently. Every substantive local-law answer comes from the outside-counsel briefing request, not from this skill. If the plan is adapted for another country later, re-run the briefing.

```markdown
[WORK-PRODUCT HEADER — per plugin config ## Outputs — differs by role; see `## Who's using this`]

## International Expansion: [Country] — [Date]

**First hire target:** [date]
**Headcount (12 months):** [N]
**Roles:** [list]
**Tracker:** ~/.claude/plugins/config/claude-for-legal/employment-legal/expansion-[slug].yaml

---

### EOR vs. Entity

[Framing from Step 2 — table, PE risk flag if applicable, questions for CFO/tax]

---

### Who needs to be looped in — and what to ask them

**Tax counsel** — [N] questions
[Questions from Step 3]

**Finance / Payroll** — [N] questions
[Questions from Step 3]

**HR / Total Rewards** — [N] questions
[Questions from Step 3]

**Outside counsel** — see briefing request below
[Full briefing request from Step 4]

---

### Open items ([N] total)

| # | Item | Owner | Status |
|---|---|---|---|
| 1 | [item] | [owner] | Open |
[etc.]

---

Run `/employment-legal:expansion-update [country]` to update status
as items close.
```
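
The "Open items" section of this template can be generated from the tracker so that the count and the rows never drift apart. The sketch below uses a hypothetical `render_open_items` name and assumes that items with status `done` are left out of both the table and the total.

```python
def render_open_items(items: list) -> str:
    """Hypothetical helper: render the Open items section from tracker entries."""

    def cell(text: str) -> str:
        # Escape pipes so item text cannot break the Markdown table.
        return text.replace("|", "\\|")

    # Assumption: completed items are not counted as open.
    remaining = [entry for entry in items if entry["status"] != "done"]
    lines = [
        f"### Open items ({len(remaining)} total)",
        "",
        "| # | Item | Owner | Status |",
        "|---|---|---|---|",
    ]
    for entry in remaining:
        lines.append(
            f"| {entry['id']} | {cell(entry['item'])} | {cell(entry['owner'])} "
            f"| {entry['status'].capitalize()} |"
        )
    return "\n".join(lines)
```

Using the tracker `id` in the `#` column, rather than renumbering, keeps row numbers stable as items close.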

## What this skill does NOT do

- Advise on specific local employment law — that is outside counsel's job.
- Make the EOR vs. entity decision; it frames the decision for the CFO and
  tax counsel.
- Draft the local employment agreement; it flags that outside counsel must
  review or draft it.
- State country-specific rules from its own knowledge — every country is
  routed through an outside-counsel briefing.
- Substitute for outside counsel engagement — every new country requires
  local counsel, no exceptions.
