---
name: investigation-add
description: >
  Add data (documents, interview notes, or observations) to an open
  investigation. Processes batches against the documented pull criteria,
  surfaces significant items, and logs everything reviewed for coverage
  verification. Use when new evidence, interview notes, or document
  productions come in for an open investigation.
argument-hint: "[matter name or slug, then paste or attach data]"
---

# /investigation-add

Adds data to an open investigation log. Processes document batches against
the documented pull criteria, surfaces significant items, and logs everything
reviewed so coverage can be verified.

## Instructions

1. Load `~/.claude/plugins/config/claude-for-legal/employment-legal/CLAUDE.md`.
2. Load the `internal-investigation` reference skill and run Mode 2 (Add data).
3. After processing, show the surface ratio and the list of surfaced items.
4. If the data covers an item on the sources checklist, prompt the user to
   update the checklist.
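
The bookkeeping behind steps 2 to 4 can be sketched as below: log every item
reviewed, surface the items that meet a pull criterion, and
flag checklist sources the batch covers. This is a minimal sketch, not the
Mode 2 procedure. `Item`, `process_batch`, the log fields, the keyword
criterion, and the sample data are all hypothetical. The
`internal-investigation` skill's rules control wherever they differ.

```python
from dataclasses import dataclass
from typing import Callable


@dataclass
class Item:
    """Hypothetical shape for one reviewed item."""
    item_id: str
    source: str  # e.g. "email export"; compared with checklist entries
    text: str


def process_batch(
    items: list[Item],
    criteria: dict[str, Callable[[Item], bool]],
    open_checklist: set[str],
) -> dict:
    """Hypothetical helper: log every item and report what surfaced."""
    # Log every item, surfaced or not, so coverage can be verified later.
    log = []
    for item in items:
        matched = [name for name, test in criteria.items() if test(item)]
        log.append({"item_id": item.item_id, "matched": matched})

    # An item surfaces when it meets at least one criterion.
    surfaced = [entry["item_id"] for entry in log if entry["matched"]]

    # Open checklist sources present in this batch; prompt before updating.
    covered = sorted({item.source for item in items} & open_checklist)
    return {"log": log, "surfaced": surfaced, "covered": covered}


# Hypothetical sample data and a stand-in keyword criterion.
batch = [
    Item("1", "email export", "Re: overtime complaint"),
    Item("2", "email export", "Lunch order"),
    Item("3", "interview notes", "Witness recalled the complaint"),
    Item("4", "email export", "Parking update"),
]
criteria = {"mentions complaint": lambda item: "complaint" in item.text.lower()}
result = process_batch(batch, criteria, {"interview notes", "personnel file"})

print(f"Surfaced {len(result['surfaced'])} of {len(result['log'])}")  # Surfaced 2 of 4
print(result["covered"])  # ['interview notes']
```

The log keeps the non-surfaced items on purpose: without them, there is no
record of what was reviewed.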

## Examples

```
/employment-legal:investigation-add [matter name]
[paste interview notes]
```

```
/employment-legal:investigation-add [matter name]
[attach email export]
```

> The detailed needle-finding process, log entry format, surface-ratio rules,
> and sources-checklist tracking live in the `internal-investigation` reference
> skill. Load it before doing substantive work.
