---
name: investigation-memo
description: >
  Draft or update the privileged investigation memo from the investigation log.
  Use when an investigation is far enough along for a first cut of the memo, or
  when new data has been added and the existing draft needs updating.
argument-hint: "[matter name]"
---

# /investigation-memo

Drafts the first cut of the privileged investigation memo from the investigation
log, or updates an existing draft when new data has been added.

## Instructions

1. Load the `internal-investigation` reference skill and run Mode 4 (Draft or update memo).
2. If drafting for the first time, warn if high-priority sources are still
   open on the checklist.
3. If updating an existing draft, show what changed before rewriting it.
4. Mark all output PRIVILEGED AND CONFIDENTIAL — ATTORNEY WORK PRODUCT.
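
Steps 2 through 4 can be sketched as a draft-or-update branch. This is a
minimal sketch, not the skill's actual logic: `Source`, `prepare_memo`, and
their fields and parameters are hypothetical names.
The memo body itself comes from Mode 4 (step 1).

```python
from dataclasses import dataclass
from typing import List, Optional, Tuple

# Privilege marking from step 4 (\u2014 is the dash in the marking).
BANNER = "PRIVILEGED AND CONFIDENTIAL \u2014 ATTORNEY WORK PRODUCT"


@dataclass
class Source:
    """Hypothetical shape of one checklist entry."""
    name: str
    high_priority: bool
    is_open: bool


def prepare_memo(
    new_body: str,
    checklist: List[Source],
    changes: Optional[List[str]] = None,
) -> Tuple[str, str]:
    """Hypothetical helper: return (review notes, marked memo text)."""
    if changes is None:
        # Step 2: first draft, so warn on each open high-priority source.
        notes = [
            f"WARNING: high-priority source still open: {source.name}"
            for source in checklist
            if source.high_priority and source.is_open
        ]
    else:
        # Step 3: update, so list what changed.
        notes = list(changes)

    # Step 4: both outputs start with the privilege marking.
    review = "\n".join([BANNER, *notes])
    memo = f"{BANNER}\n\n{new_body}"
    return review, memo
```

Returning the review notes separately lets the caller show the warnings or
what changed before the memo is written or overwritten.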

## Examples

Draft the first memo for a matter:

```
/employment-legal:investigation-memo [matter name]
```

Run the same command to update the memo if one already exists:

```
/employment-legal:investigation-memo [matter name]
```

> The detailed memo structure, credibility-assessment framework, and update
> rules live in the `internal-investigation` reference skill. Load it before
> doing substantive work.
