---
name: investigation-open
description: >
  Open a new internal investigation matter: run intake, generate the sources
  checklist, and create the persistent investigation log. Use when a complaint
  or allegation comes in and the attorney needs to set up a privileged
  investigation workspace.
argument-hint: "[brief description of the allegation]"
---

# /investigation-open

Opens a new internal investigation matter: runs intake, generates the sources
checklist, and creates the persistent investigation log.

## Instructions

1. Load `~/.claude/plugins/config/claude-for-legal/employment-legal/CLAUDE.md`.
2. Load the `internal-investigation` reference skill and run Mode 1 (Open).
3. If a matter with the same slug already exists, warn the attorney before
   overwriting it.
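
The duplicate-slug check in step 3 can be pictured as the minimal sketch below.
It is illustrative only: the names `overwrite_warning` and `matters_dir` are the
sketch's own. The layout follows the employment-legal `matter-workspace` skill,
where each matter lives at `matters/<slug>/` and slugs are lowercase with
hyphens.

```python
from pathlib import Path
from typing import Optional


def overwrite_warning(matters_dir: Path, slug: str) -> Optional[str]:
    """Hypothetical helper: return a warning if the matter exists, else None.

    Each matter is stored at matters_dir/<slug>.
    """
    if not slug:
        # An empty slug would resolve to matters_dir itself, so reject it.
        raise ValueError("slug must not be empty")
    if (matters_dir / slug).exists():
        # Read-only check: nothing is created, changed, or deleted here.
        return f"Matter '{slug}' already exists."
    return None
```

The check only reads from disk, so the warning can be raised before anything in
the existing matter is touched.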

## Examples

With a brief description of the allegation:

```
/employment-legal:investigation-open
Harassment complaint filed against a manager in the Austin office.
```

With no description (the skill will ask for details):

```
/employment-legal:investigation-open
```

> The detailed intake, privilege-formation requirements, sources checklist, and
> log templates live in the `internal-investigation` reference skill. Load it
> before doing any substantive work.
