---
name: investigation-query
description: >
  Ask questions of an open investigation log: what witnesses said, where
  accounts conflict, what gaps exist, and what the strongest evidence is on
  each issue. Use when the attorney needs to query the investigation record
  without re-reading every entry.
argument-hint: "[matter name] [question]"
---

# /investigation-query

Answers questions from the investigation log: what witnesses said,
where accounts conflict, what gaps exist, and what the strongest evidence
is on each issue.

## Instructions

1. Load the `internal-investigation` reference skill and run Mode 3 (Query).
2. Always cite the ID of each log entry the answer relies on.
3. If the log contains nothing relevant to the question, say so explicitly:
   "I have not seen any information on [topic] in this investigation log
   ([N] entries reviewed)". Then offer to flag the topic as a gap.
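
Steps 2 and 3 can be sketched in code to show the two possible shapes of an
answer: cited entries, or the explicit "nothing found" statement with a gap
offer. This is a minimal sketch, not the Mode 3 process itself. `LogEntry`,
`answer_query`, the `[ID]` citation format, the wording of the gap offer, and
the sample entries are all hypothetical, and a plain substring match stands in
for the real relevance judgment.

```python
from dataclasses import dataclass


@dataclass(frozen=True)
class LogEntry:
    # Two of the `log.yaml` fields defined in the `internal-investigation` skill.
    entry_id: int
    summary: str


def answer_query(log: list[LogEntry], topic: str) -> str:
    """Hypothetical helper: return cited entries, or the no-information notice."""
    # Case-insensitive substring matching stands in for relevance.
    needle = topic.lower()
    hits = [entry for entry in log if needle in entry.summary.lower()]

    if not hits:
        # Step 3: say so explicitly, report the entry count, and offer a gap flag.
        # The closing question is this example's own wording.
        return (
            f"I have not seen any information on {topic} in this investigation "
            f"log ({len(log)} entries reviewed). Flag this as a gap?"
        )

    # Step 2: prefix every line with its entry ID (this example's "[ID]" format).
    return "\n".join(f"[{entry.entry_id}] {entry.summary}" for entry in hits)


# Hypothetical sample entries, for illustration only.
sample_log = [
    LogEntry(1, "Respondent described the December team dinner."),
    LogEntry(2, "Complainant described a one-on-one meeting."),
]

print(answer_query(sample_log, "December team dinner"))
print(answer_query(sample_log, "expense reports"))
```

The count in the notice is the size of the whole log rather than the number of
matches.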

## Examples

```
/employment-legal:investigation-query [matter name]
What did the respondent say about the December team dinner?
```

```
/employment-legal:investigation-query [matter name]
Where do the complainant's and respondent's accounts conflict?
```

```
/employment-legal:investigation-query [matter name]
What do we still need?
```

> The detailed log-query process, citation rules, and gap-flagging templates
> live in the `internal-investigation` reference skill. Load it before doing
> substantive work.
