---
name: investigation-summary
description: >
  Draft an audience-specific summary (HR, leadership, or outside counsel) from
  the privileged investigation memo. Use when an investigation memo
  needs to be communicated to an audience that should not see the full
  privileged work product.
argument-hint: "[matter name] [audience: hr / leadership / outside-counsel]"
---

# /investigation-summary

Drafts a stripped-down, audience-appropriate summary from the privileged
investigation memo. HR summaries contain no privilege analysis. Leadership
summaries are high-level. Outside counsel briefings include full context.

## Instructions

1. Load the `internal-investigation` reference skill and run Mode 5 (Audience summary).
2. If no memo exists yet, offer to draft it before producing any summary.
3. For HR summaries, exclude attorney mental impressions, credibility
   methodology, and legal exposure analysis.
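
The missing-memo check and the HR exclusions above can be sketched as a filter.
This is a minimal sketch, assuming the memo is already split into tagged
sections. The function name, the tag names, and the HR-eligible list are
hypothetical; only the three excluded categories come from this skill.

```python
from typing import Dict, Optional

# Hypothetical tags for the three categories HR summaries must not include.
HR_EXCLUDED = frozenset({
    "mental_impressions",
    "credibility_methodology",
    "legal_exposure",
})

# Assumption: illustrative sections that HR may see. The actual rules live in
# the internal-investigation reference skill.
HR_ELIGIBLE = frozenset({"allegations", "findings", "recommended_actions"})


def select_hr_sections(memo: Optional[Dict[str, str]]) -> Dict[str, str]:
    """Hypothetical helper: keep only the memo sections eligible for HR."""
    if not memo:
        # There is nothing to summarize, so the caller should offer to draft the memo.
        raise LookupError("No memo exists yet; offer to draft it first.")

    # Fail closed: an unclassified section might contain privileged analysis.
    unknown = set(memo) - HR_EXCLUDED - HR_ELIGIBLE
    if unknown:
        raise ValueError(f"Unclassified sections need review: {sorted(unknown)}")

    return {tag: text for tag, text in memo.items() if tag in HR_ELIGIBLE}


# Placeholder memo content, for illustration only.
sample_memo = {
    "allegations": "placeholder text",
    "findings": "placeholder text",
    "legal_exposure": "placeholder text",
}
print(list(select_hr_sections(sample_memo)))  # ['allegations', 'findings']
```

The sketch stops on an unknown tag instead of passing it through, so a new
section cannot reach HR by default. Filtering by section cannot catch an
attorney impression written inside an eligible section, so the retained text
still needs a read-through.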

## Examples

```
/employment-legal:investigation-summary [matter name] hr
```

```
/employment-legal:investigation-summary [matter name] leadership
```

```
/employment-legal:investigation-summary [matter name] outside-counsel
```
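
In each invocation above, the audience is the last token. A minimal sketch of
reading the arguments, assuming a matter name may contain spaces; the function
name and the sample matter name are hypothetical.

```python
from typing import Tuple

# The three audience values listed in the argument hint.
AUDIENCES = ("hr", "leadership", "outside-counsel")


def parse_arguments(raw: str) -> Tuple[str, str]:
    """Hypothetical helper: split raw arguments into (matter name, audience)."""
    # Assumption: matter names may contain spaces, so split once from the right.
    parts = raw.strip().rsplit(maxsplit=1)
    if len(parts) != 2 or parts[1].lower() not in AUDIENCES:
        # Do not guess: the audience determines how much of the memo is disclosed.
        raise ValueError(f"Expected a matter name followed by one of {AUDIENCES}")
    return parts[0], parts[1].lower()


# "Example Matter" is a placeholder name.
print(parse_arguments("Example Matter hr"))  # ('Example Matter', 'hr')
```

A missing or unrecognized audience raises an error instead of falling back to
a default, because the wrong default could disclose more of the memo than the
reader should see.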

> Detailed audience-stripping rules and summary templates live in the
> `internal-investigation` reference skill. Load it before doing substantive
> work.
