---
name: leave-tracker
description: >
  Check open leaves for deadline alerts and required decisions. Surfaces only
  the leaves that require action and explains why; it is not a status board.
  Use weekly, or whenever the attorney needs to know which leaves have
  upcoming designation, certification, or exhaustion deadlines.
argument-hint: "[no arguments; works from HRIS or leave-register.yaml]"
---

# /leave-tracker

Checks all open leaves with hard legal deadlines and surfaces only those that
require a decision or action. It is not a status board: it tells you what you
need to do and why.

## Instructions

1. Load the `leave-tracker` agent and run the full workflow.

2. If no HRIS is connected and
   `~/.claude/plugins/config/claude-for-legal/employment-legal/leave-register.yaml`
   does not exist, prompt the attorney to either upload a leave spreadsheet or
   add entries with `/employment-legal:log-leave`.

3. Raise alerts only for leaves that require action. Summarize each clean leave
   (one with no action required) in a single line.
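
Steps 2 and 3 can be sketched roughly as follows. This is a minimal
illustration, not the `leave-tracker` agent's actual logic. The `Leave` record,
the `choose_source` and `triage` helpers, the 7-day alert window, and the
preference for the HRIS over the register are all assumptions. The sketch takes
deadline dates as given and does not compute them from any leave law.

```python
from dataclasses import dataclass, field
from datetime import date
from pathlib import Path

REGISTER = Path(
    "~/.claude/plugins/config/claude-for-legal/employment-legal/leave-register.yaml"
).expanduser()
ALERT_WINDOW_DAYS = 7  # assumption: one week, matching the weekly run


@dataclass
class Leave:
    """Hypothetical record; the real register schema may differ."""
    ref: str
    # Deadline kind (designation, certification, exhaustion) -> due date.
    deadlines: dict = field(default_factory=dict)


def choose_source(hris_connected, register=REGISTER):
    """Hypothetical helper for step 2: decide where leave data comes from."""
    if hris_connected:  # assumption: the HRIS wins when both are available
        return "hris"
    if register.exists():
        return "register"
    return "prompt"  # ask for a spreadsheet or /employment-legal:log-leave


def triage(leaves, today, window=ALERT_WINDOW_DAYS):
    """Hypothetical helper for step 3: return (alerts, one-line summaries)."""
    alerts, clean = [], []
    for leave in leaves:
        # Overdue deadlines have a negative day count, so they also qualify.
        due = sorted(
            (when, kind)
            for kind, when in leave.deadlines.items()
            if (when - today).days <= window
        )
        if not due:
            clean.append(f"{leave.ref}: no action needed")
        for when, kind in due:
            days = (when - today).days
            status = f"overdue by {-days} day(s)" if days < 0 else f"due in {days} day(s)"
            alerts.append(f"{leave.ref}: {kind} {status}")
    return alerts, clean


if __name__ == "__main__":
    # Made-up entries for illustration only.
    sample = [
        Leave("leave-A", {"certification": date(2025, 1, 9)}),
        Leave("leave-B", {"exhaustion": date(2025, 3, 1)}),
    ]
    alerts, clean = triage(sample, today=date(2025, 1, 6))
    print("\n".join(alerts + clean))
```

The window should be at least as long as the gap between runs. Otherwise a
deadline could be outside the window at one check and already past at the next.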

## Examples

```
/employment-legal:leave-tracker
```

Run this weekly: set a Monday-morning reminder to invoke
`/employment-legal:leave-tracker`. Claude Code agents do not schedule
themselves, so automated scheduling requires a separate integration (a calendar
reminder, a cron job, etc.).
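
One way to set up the calendar reminder is to generate an iCalendar (`.ics`)
event that repeats every Monday. This is a sketch under assumptions: the 09:00
start, the 15-minute duration, the `weekly_reminder` helper, and the `UID` and
`PRODID` values are hypothetical placeholders. The event only reminds a person
to run the command; it does not invoke the skill.

```python
from datetime import date, datetime, timedelta, timezone


def weekly_reminder(today):
    """Hypothetical helper: build a weekly Monday reminder as iCalendar text."""
    # weekday() is 0 on Monday, so this yields today or the coming Monday.
    monday = today + timedelta(days=(7 - today.weekday()) % 7)
    stamp = datetime.now(timezone.utc).strftime("%Y%m%dT%H%M%SZ")
    text = "Run /employment-legal:leave-tracker"
    lines = [
        "BEGIN:VCALENDAR",
        "VERSION:2.0",
        "PRODID:-//example//leave-tracker reminder//EN",  # placeholder value
        "BEGIN:VEVENT",
        "UID:leave-tracker-weekly@example.com",  # placeholder value
        f"DTSTAMP:{stamp}",
        # Assumption: 09:00, with no time zone, so it follows local time.
        f"DTSTART:{monday:%Y%m%d}T090000",
        "DURATION:PT15M",  # assumption
        "RRULE:FREQ=WEEKLY;BYDAY=MO",
        f"SUMMARY:{text}",
        "BEGIN:VALARM",
        "ACTION:DISPLAY",
        f"DESCRIPTION:{text}",
        "TRIGGER:PT0S",  # alert at the event start time
        "END:VALARM",
        "END:VEVENT",
        "END:VCALENDAR",
    ]
    # iCalendar content lines end with CRLF.
    return "\r\n".join(lines) + "\r\n"


if __name__ == "__main__":
    print(weekly_reminder(date.today()), end="")
```

Save the returned text to an `.ics` file in binary mode, so the CRLF line
endings are preserved, and import it into your calendar.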
