---
name: log-leave
description: >
  Add a new leave to the leave register with the minimum information needed to
  start tracking deadlines. Use when an employee goes on leave and you want the
  tracker to watch designation, certification, and exhaustion clocks from day
  one.
argument-hint: "[describe the leave — employee/role, type, jurisdiction, start date]"
---

# /log-leave

Adds a new leave entry to `~/.claude/plugins/config/claude-for-legal/employment-legal/leave-register.yaml` with the minimum
information needed to start tracking deadlines. Use when an employee goes on
leave and you want the tracker to watch the designation, certification, and
exhaustion clocks from day one.

## Instructions

1. Read the jurisdiction table and the Systems section of `~/.claude/plugins/config/claude-for-legal/employment-legal/CLAUDE.md`.

2. Ask all of the following in a single prompt, not one at a time:

   > A few quick questions to set up leave tracking:
   >
   > - Employee name or role (anonymized is fine)
   > - Where do they work? (State — this determines which rules apply)
   > - Leave type: FMLA / state leave (which state) / USERRA / ADA accommodation
   > - Leave start date
   > - Is this intermittent leave?
   > - Expected return date (if known — leave blank if not)
   > - Has the designation notice been sent? If yes, when?
   > - Has medical certification been requested? If yes, when?

3. Using the jurisdiction table in `~/.claude/plugins/config/claude-for-legal/employment-legal/CLAUDE.md`, look up the applicable leave
   entitlement (hours/weeks) for this leave type in this jurisdiction.

4. Compute the first upcoming deadline based on the information provided:
   - Designation not yet sent → deadline is 5 business days from leave start
   - Med cert requested but not received → deadline is 15 days from request date
   - Both sent and received → next deadline is at 75% exhaustion

5. Write a new entry to `~/.claude/plugins/config/claude-for-legal/employment-legal/leave-register.yaml` using the leave register
   format from the leave-tracker agent. If the file doesn't exist, create it.

6. Confirm with a single line:
   > "Logged. [Employee/Role] — [Leave type] — [Jurisdiction] — started [date].
   > First deadline: [what it is and when]. Leave tracker will alert automatically."
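
The deadline rules in step 4 can be sketched as below. This is a minimal
sketch, assuming business days are Monday through Friday with no holiday
calendar. The 15-day certification window counts calendar days, the earliest
open clock wins, and the 75% checkpoint applies once designation is sent and
certification is received. The function and parameter names are hypothetical.

```python
from datetime import date, timedelta
from typing import Optional, Tuple


def add_business_days(start: date, days: int) -> date:
    """Count forward `days` weekdays. Assumption: holidays are not skipped."""
    current = start
    while days > 0:
        current += timedelta(days=1)
        if current.weekday() < 5:  # Monday=0 ... Friday=4
            days -= 1
    return current


# Hypothetical helper: names and signature are illustrative only.
def first_deadline(
    start: date,
    entitlement_weeks: float,
    intermittent: bool,
    designation_sent: Optional[date],
    cert_requested: Optional[date],
    cert_received: bool,
) -> Tuple[str, Optional[date]]:
    """Return (what is due, when), or (what is due, None) if no date is projectable."""
    pending = []
    if designation_sent is None:
        pending.append((add_business_days(start, 5), "designation notice"))
    if cert_requested is not None and not cert_received:
        # The 15 days are calendar days.
        pending.append((cert_requested + timedelta(days=15), "medical certification"))
    if pending:
        due, label = min(pending)  # tuples sort by date first, so earliest wins
        return label, due
    if not cert_received:
        # Designation sent, no certification requested: step 4 gives no rule.
        return "no step 4 rule applies", None
    # Both sent and received: use the 75% checkpoint.
    if intermittent:
        # Usage is irregular, so the checkpoint depends on hours actually taken.
        return "75% exhaustion", None
    return "75% exhaustion", start + timedelta(weeks=entitlement_weeks * 0.75)


# Illustrative inputs: continuous leave, 12-week entitlement, nothing sent yet.
print(first_deadline(date(2025, 3, 3), 12, False, None, None, False))
# ('designation notice', datetime.date(2025, 3, 10))
```

Counting from leave start is a simplification: under the FMLA regulations, the
five-business-day designation clock runs from when the employer has enough
information to determine that the leave qualifies.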

## Examples

```
/employment-legal:log-leave
```

```
/employment-legal:log-leave
Sarah (Sr. Engineer, works in California) just started FMLA today for a
serious health condition. Intermittent. No designation sent yet.
```
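
For the second invocation, the write in step 5 might look like the sketch
below. The register is a top-level YAML list, and the sketch assumes the file
ends in a newline. The field names are some of those in the leave-tracker
agent's format; the date and `append_entry` are hypothetical placeholders, and
the real entry must follow the leave-tracker agent's format.

```python
import json
import tempfile
from pathlib import Path


# Hypothetical helper. The register is a top-level YAML list.
# Assumption: its last line ends in a newline.
def append_entry(register: Path, entry: dict) -> None:
    """Append one flat entry as a YAML list item, creating the file if needed."""
    register.parent.mkdir(parents=True, exist_ok=True)
    # JSON scalars (quoted strings, true/false, null) are also valid YAML values.
    lines = [
        f"{key}: {json.dumps(value, ensure_ascii=False)}"
        for key, value in entry.items()
    ]
    block = "- " + "\n  ".join(lines) + "\n"
    with register.open("a", encoding="utf-8") as handle:  # "a" creates if missing
        handle.write(block)


# Field names from the leave register format; the start date stands in for "today" (a Monday).
entry = {
    "employee_id": "Sarah (Sr. Engineer)",
    "jurisdiction": "California",
    "leave_type": "FMLA",
    "leave_start": "2025-03-03",
    "intermittent": True,
    "expected_return": None,
    "designation_sent": False,
}

# A temporary directory keeps the demo away from the real register.
register = Path(tempfile.mkdtemp()) / "employment-legal" / "leave-register.yaml"
append_entry(register, entry)
print(register.read_text(encoding="utf-8"))
```

Appending rather than rewriting the file leaves existing entries and comments
untouched.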
