---
name: matter-workspace
description: >
  Manage matter workspaces: create, list, switch, or close a matter, or detach
  and work at practice level, so context from one client engagement never
  leaks into another. Use when a multi-client practitioner says "new matter",
  "switch matter", "list my matters", "close this matter", or needs to manage
  which matter is active.
argument-hint: "<new | list | switch | close | none> [slug]"
---

# /matter-workspace

Practitioners work across multiple clients and matters. A matter workspace keeps the context of one client or engagement separate from every other. This skill manages those workspaces.

## Subcommands

- `/employment-legal:matter-workspace new <slug>`: create a new matter workspace, run a short intake, write `matter.md`
- `/employment-legal:matter-workspace list`: list matters with their status and mark the active one
- `/employment-legal:matter-workspace switch <slug>`: set the active matter
- `/employment-legal:matter-workspace close <slug>`: archive a matter (move to `~/.claude/plugins/config/claude-for-legal/employment-legal/matters/_archived/`, never delete)
- `/employment-legal:matter-workspace none`: detach from any active matter and work at practice level only

## Instructions

1. Read `~/.claude/plugins/config/claude-for-legal/employment-legal/CLAUDE.md` and confirm the `## Matter workspaces` section is populated. If `Enabled` is `✗`, tell the user: "Matter workspaces are off. You're configured as an in-house practice with one client, so the plugin works from practice-level context automatically. If you actually work across multiple clients, re-run `/employment-legal:cold-start-interview --redo` and select a private-practice setting. Otherwise, you don't need `/matter-workspace` at all." Then stop. Don't treat this as an error; the disabled state is the expected one for in-house users.
2. If workspaces are enabled, follow the detailed steps in `## Subcommand logic` below.
3. Dispatch on the first token of `$ARGUMENTS`:
   - `new` → run the intake interview, write `~/.claude/plugins/config/claude-for-legal/employment-legal/matters/<slug>/matter.md`, seed `history.md` and `notes.md`.
   - `list` → enumerate `~/.claude/plugins/config/claude-for-legal/employment-legal/matters/*/matter.md`, print a table, mark the active matter.
   - `switch` → update the `Active matter:` line in the practice-level CLAUDE.md.
   - `close` → log the close date in `history.md`, then move `~/.claude/plugins/config/claude-for-legal/employment-legal/matters/<slug>/` to `~/.claude/plugins/config/claude-for-legal/employment-legal/matters/_archived/<slug>/`. If it was the active matter, detach as in `none`.
   - `none` → set `Active matter:` to `none — practice-level context only`.
4. Show the user what will change and get confirmation before writing.
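
The enabled check and the dispatch step can be sketched as below. This is a minimal illustration that reads the flag from the bold `**Enabled:** <value>` line in the practice-level CLAUDE.md and treats a missing section or flag as off, the default state. The function names are hypothetical.

```python
import re
from typing import Optional

NEEDS_SLUG = {"new", "switch", "close"}
NO_SLUG = {"list", "none"}


def workspaces_enabled(claude_md: str) -> bool:
    """Hypothetical helper: True unless the flag is ✗ or absent."""
    # Limit the search to the `## Matter workspaces` section.
    section = re.search(
        r"^## Matter workspaces[ \t]*$(.*?)(?=^## |\Z)", claude_md, re.M | re.S
    )
    if section is None:
        return False  # No section: fall back to the default (off).
    # The flag is a bold `**Enabled:** <value>` line.
    flag = re.search(r"^\*\*Enabled:\*\*[ \t]*(\S+)", section.group(1), re.M)
    return flag is not None and flag.group(1) != "✗"


def parse_arguments(arguments: str) -> tuple[str, Optional[str]]:
    """Hypothetical helper: split $ARGUMENTS into (subcommand, slug)."""
    tokens = arguments.split()
    if not tokens:
        raise ValueError("expected one of: new, list, switch, close, none")
    command = tokens[0]
    if command in NO_SLUG:
        return command, None
    if command in NEEDS_SLUG:
        if len(tokens) < 2:
            raise ValueError(f"`{command}` needs a slug")
        return command, tokens[1]
    raise ValueError(f"unknown subcommand: {command}")
```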

## Notes

- The skill never reads across matters unless `Cross-matter context` is `on` in the practice-level CLAUDE.md.
- Archiving is not deletion — closed matters remain readable for retention/conflicts purposes.
- Slugs are lowercase with hyphens. If a slug is reused across archived and active, the archived one is preserved under `_archived/<slug>/`.

---

## Reference

Multi-client practitioners (private practice: solo, small firm, large firm) work across many matters. Context from one must not leak into another. This skill is the thin file-management layer that keeps them separate.

**Default state is off.** In-house users never see this; they run at practice level only. Matter workspaces turn on at cold-start for private-practice users, or when the user edits `## Matter workspaces` in the practice-level CLAUDE.md. If `Enabled` is `✗`, this skill does not run; instead it explains the disabled state and suggests `/employment-legal:cold-start-interview --redo` for users who actually need matter isolation.

## Storage layout

All matter data lives under:

```
~/.claude/plugins/config/claude-for-legal/employment-legal/
├── CLAUDE.md                       # practice-level profile
└── matters/
    ├── <slug>/
    │   ├── matter.md               # client, counterparty, matter type, key facts, overrides
    │   ├── history.md              # dated log of events, decisions, drafts, reviews
    │   ├── notes.md                # free-form working notes
    │   └── outputs/                # skill outputs for this matter (optional subfolder)
    └── _archived/
        └── <slug>/                 # closed matters — readable but not active
```

Slugs are lowercase with hyphens. Examples: `acme-msa-2026`, `zenith-renewal`, `vendor-xyz-nda`.
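
One way to check the slug rule is a full-string pattern match. This sketch allows digits (as in `acme-msa-2026`); `is_valid_slug` is a hypothetical name.

```python
import re

# Lowercase letters, digits, and hyphens.
SLUG_RE = re.compile(r"[a-z0-9-]+")


def is_valid_slug(slug: str) -> bool:
    """Hypothetical helper: True if the whole string matches the slug rule."""
    return SLUG_RE.fullmatch(slug) is not None
```

Because a slug becomes a folder name, the same pattern also rejects `_archived` and path fragments such as `../other`.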

## Active matter is in the practice CLAUDE.md

The `Active matter:` line under `## Matter workspaces` in the practice-level CLAUDE.md is the single source of truth. Switching a matter edits that line. No separate state file.
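
Reading that line might look like the following sketch. It matches the bold `**Active matter:**` line and treats an empty value or the initial `none` the same as the detached value; `read_active_matter` is a hypothetical name.

```python
import re
from typing import Optional

# The detached value this skill writes (\u2014 is the dash in that string).
DETACHED = "none \u2014 practice-level context only"


def read_active_matter(claude_md: str) -> Optional[str]:
    """Hypothetical helper: return the active slug, or None when detached."""
    section = re.search(
        r"^## Matter workspaces[ \t]*$(.*?)(?=^## |\Z)", claude_md, re.M | re.S
    )
    if section is None:
        raise ValueError("no `## Matter workspaces` section")
    # A bold `**Active matter:** <value>` line.
    line = re.search(r"^\*\*Active matter:\*\*[ \t]*(.*)$", section.group(1), re.M)
    if line is None:
        raise ValueError("no `Active matter:` line")
    value = line.group(1).strip()
    return None if value in ("", "none", DETACHED) else value
```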

## Subcommand logic

### `new <slug>`

1. Confirm slug is not already present in `matters/<slug>/` or `matters/_archived/<slug>/`. If reused, ask the user to pick a different slug.
2. Run the intake interview:
   - **Client** (the party we represent, or the internal business unit if in-house)
   - **Counterparty** (the other side — may be multiple)
   - **Matter type** (read the plugin's practice profile for typical categories; for employment-legal: hire | termination | investigation | leave | accommodation | classification | country expansion | policy project | other)
   - **Confidentiality level** (standard | heightened | clean-team — heightened prompts extra care in cross-matter settings)
   - **Key facts** (2–5 sentences: what this matter is about, who the stakeholders are, what's at stake)
   - **Matter-specific overrides to the practice playbook** (e.g., "client requires a 24-month limitation-of-liability (LoL) cap, not 12", "counterparty is a strategic partner, so use a relationship-preserving tone")
   - **Related matters** (slugs of any connected matters)
3. Write `matters/<slug>/matter.md` using the template below.
4. Seed `matters/<slug>/history.md` with a single "Opened" entry.
5. Create an empty `matters/<slug>/notes.md`.
6. Do **not** auto-switch to the new matter. Ask: "Want to switch to `<slug>` now? (`/employment-legal:matter-workspace switch <slug>`)"
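
The file operations in these steps can be sketched as follows, assuming the slug is already validated, the intake is done, and the user has confirmed. `create_matter` and its parameters are hypothetical: `title` stands for the client and short description, and `matter_md` is the filled-in template.

```python
from datetime import date
from pathlib import Path


def create_matter(
    matters: Path, slug: str, title: str, matter_md: str, opened: date
) -> Path:
    """Hypothetical helper: write the three files for a new matter."""
    folder = matters / slug
    # Refuse a slug that exists in either the active or the archived tree.
    if folder.exists() or (matters / "_archived" / slug).exists():
        raise FileExistsError(f"slug already used: {slug}")
    folder.mkdir(parents=True)
    (folder / "matter.md").write_text(matter_md, encoding="utf-8")
    # Seed the log with a single "Opened" entry.
    history = (
        f"# History: {title}\n\n"
        "Append-only event log. Most recent at top.\n\n"
        "---\n\n"
        f"## {opened.isoformat()} \u2014 Matter opened\n\n"
        f"Intake completed. Slug: `{slug}`. Status: active.\n"
    )
    (folder / "history.md").write_text(history, encoding="utf-8")
    (folder / "notes.md").touch()  # Starts empty.
    return folder
```

The sketch never opens CLAUDE.md, which is what keeps the active matter unchanged until the user asks to switch.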

### `list`

Enumerate `matters/*/matter.md`. Read each file's front-matter or first few lines to extract status. Print a table:

| Slug | Client | Matter type | Status | Opened | Active |
|---|---|---|---|---|---|

Mark the currently active matter with `*` in the `Active` column. List matters in `_archived/*` under a separate "Archived" heading if any exist.
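
A rough sketch of the listing, assuming each `matter.md` follows the template in this file (`**Field:** value` lines and a `## Matter type` section). The helper names and the heading level for "Archived" are assumptions.

```python
import re
from pathlib import Path
from typing import Optional

HEADER = (
    "| Slug | Client | Matter type | Status | Opened | Active |\n"
    "|---|---|---|---|---|---|"
)


def _first(pattern: str, text: str) -> str:
    """Return the first capture group, with pipes escaped for the table."""
    match = re.search(pattern, text, re.M)
    return match.group(1).strip().replace("|", "\\|") if match else ""


def _table(folder: Path, active: Optional[str]) -> str:
    rows = [HEADER]
    # `*` matches one level, so `_archived/<slug>/matter.md` is not included.
    for path in sorted(folder.glob("*/matter.md")):
        text = path.read_text(encoding="utf-8")
        slug = path.parent.name
        cells = [
            slug,
            _first(r"^\*\*Client:\*\*[ \t]*(.*)$", text),
            _first(r"^## Matter type\s+([^#\s].*)$", text),
            _first(r"^\*\*Status:\*\*[ \t]*(.*)$", text),
            _first(r"^\*\*Opened:\*\*[ \t]*(.*)$", text),
            "*" if slug == active else "",
        ]
        rows.append("| " + " | ".join(cells) + " |")
    return "\n".join(rows)


def list_matters(matters: Path, active: Optional[str]) -> str:
    """Hypothetical helper: open matters first, archived matters after."""
    output = _table(matters, active)
    archived = matters / "_archived"
    if archived.is_dir() and any(archived.glob("*/matter.md")):
        # Assumption: a level-2 heading; archived matters are never active.
        output += "\n\n## Archived\n\n" + _table(archived, None)
    return output
```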

### `switch <slug>`

1. Confirm `matters/<slug>/matter.md` exists. If not, offer `/employment-legal:matter-workspace new <slug>`.
2. Edit the `Active matter:` line in the practice-level CLAUDE.md to `Active matter: <slug>`.
3. Show the user the `matter.md` summary so they can confirm they're on the right matter.
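
These steps might translate to the sketch below. It assumes a validated slug, a confirmed change, and exactly one bold `**Active matter:**` line in CLAUDE.md. `switch_matter` and `root` (the `employment-legal/` config folder) are hypothetical names.

```python
import re
from pathlib import Path


def switch_matter(root: Path, slug: str) -> str:
    """Hypothetical helper: set the active matter, return its matter.md text."""
    matter_md = root / "matters" / slug / "matter.md"
    if not matter_md.is_file():
        raise FileNotFoundError(f"no such matter; offer `new {slug}`")
    config = root / "CLAUDE.md"
    updated, count = re.subn(
        r"^\*\*Active matter:\*\*.*$",
        lambda _: f"**Active matter:** {slug}",
        config.read_text(encoding="utf-8"),
        flags=re.M,
    )
    # Assumption: anything other than one match means the config is malformed.
    if count != 1:
        raise ValueError("expected exactly one `Active matter:` line")
    config.write_text(updated, encoding="utf-8")
    return matter_md.read_text(encoding="utf-8")
```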

### `close <slug>`

1. Confirm `matters/<slug>/` exists.
2. Add a "Closed" entry with today's date at the top of the log in `matters/<slug>/history.md` (most recent first).
3. Move `matters/<slug>/` → `matters/_archived/<slug>/`.
4. If the closed matter was the active matter, set `Active matter:` to `none — practice-level context only`.
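
A minimal sketch of the close sequence, assuming `history.md` follows the seed format (newest entry directly under the `---` rule). One step is an addition for illustration: refusing to overwrite an existing archive folder. `close_matter`, `root`, and the "Matter closed" wording are hypothetical.

```python
import re
from datetime import date
from pathlib import Path

DETACHED = "none \u2014 practice-level context only"


def close_matter(root: Path, slug: str, closed: date) -> Path:
    """Hypothetical helper: log the close, archive the folder, detach if active."""
    source = root / "matters" / slug
    target = root / "matters" / "_archived" / slug
    if not source.is_dir():
        raise FileNotFoundError(f"no such matter: {slug}")
    if target.exists():  # Assumption: never overwrite an archived matter.
        raise FileExistsError(f"already archived: {slug}")

    # Insert the new entry right after the rule so the newest entry is on top.
    history = source / "history.md"
    head, rule, entries = history.read_text(encoding="utf-8").partition("\n---\n\n")
    if not rule:
        raise ValueError("history.md does not match the seed format")
    entry = f"## {closed.isoformat()} \u2014 Matter closed\n\n"
    history.write_text(head + rule + entry + entries, encoding="utf-8")

    target.parent.mkdir(exist_ok=True)
    source.rename(target)  # Move, never delete.

    # Only rewrites the line when it names the matter being closed.
    config = root / "CLAUDE.md"
    updated = re.sub(
        rf"^\*\*Active matter:\*\* {re.escape(slug)}[ \t]*$",
        lambda _: f"**Active matter:** {DETACHED}",
        config.read_text(encoding="utf-8"),
        flags=re.M,
    )
    config.write_text(updated, encoding="utf-8")
    return target
```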

### `none`

Set `Active matter:` in the practice-level CLAUDE.md to `none — practice-level context only`. Confirm with the user before writing.
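
To support that confirmation, the edit can be computed in memory and shown as a diff first. This is a sketch using the standard `difflib` module on the bold `**Active matter:**` line; `preview_detach` is a hypothetical name.

```python
import difflib
import re

DETACHED = "none \u2014 practice-level context only"


def preview_detach(claude_md: str) -> tuple[str, str]:
    """Hypothetical helper: return (new text, diff) without touching disk."""
    updated = re.sub(
        r"^\*\*Active matter:\*\*.*$",
        lambda _: f"**Active matter:** {DETACHED}",
        claude_md,
        flags=re.M,
    )
    diff = difflib.unified_diff(
        claude_md.splitlines(),
        updated.splitlines(),
        fromfile="CLAUDE.md",
        tofile="CLAUDE.md (proposed)",
        n=0,  # Show only the changed line, no surrounding context.
        lineterm="",
    )
    return updated, "\n".join(diff)
```

An empty diff means nothing would change, for example because the user is already detached.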

## `matter.md` template

```markdown
[WORK-PRODUCT HEADER — per plugin config ## Outputs — differs by role; see `## Who's using this` in the practice-level CLAUDE.md]

# Matter: [Client] — [short description]

**Slug:** [slug]
**Opened:** [YYYY-MM-DD]
**Status:** active
**Confidentiality:** [standard / heightened / clean-team]

---

## Parties

**Client:** [name]
**Counterparty:** [name(s)]

## Matter type

[vendor MSA | customer agreement | NDA | SaaS subscription | amendment | renewal | other — with one-line rationale]

## Key facts

[2–5 sentences. What this matter is about. Who the stakeholders are. What's at stake. What makes it different from the default playbook.]

## Matter-specific overrides

*Any deviation from the practice-level playbook that applies to this matter and only this matter.*

- [e.g., "LoL cap: client requires 24 months, not house standard 12."]
- [e.g., "Tone: relationship-preserving — counterparty is a strategic partner."]
- [e.g., "Governing law: must be English law, not Delaware."]

## Related matters

- [slug — one line why related]

## Notes on confidentiality

[If heightened or clean-team, describe why. Who may see matter files. Whether cross-matter context is permissible even if globally on.]
```

## `history.md` seed

```markdown
# History: [Client] — [short description]

Append-only event log. Most recent at top.

---

## [YYYY-MM-DD] — Matter opened

Intake completed. Slug: `[slug]`. Status: active.
[Any initial context worth preserving beyond matter.md — e.g., "Opened in response to inbound MSA draft from [counterparty]."]
```

## Cross-matter context

The practice-level CLAUDE.md has a `Cross-matter context:` flag. When it's `off` (the default), a skill working in matter A **never reads** files in `matters/B/` for any other `B`. Period. This is the confidentiality guarantee the setting exists to provide.

When it's `on`, a skill still loads only the active matter by default. It may read files across matter folders only when the user explicitly asks it to (e.g., "compare our position on liability caps across the last five vendor matters").
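
The rule reduces to a small predicate. This sketch assumes archived matters count as "other" matters and that files outside `matters/` are not governed by the flag. `may_read` and its parameters are hypothetical.

```python
from pathlib import Path
from typing import Optional


def may_read(
    matters: Path,
    path: Path,
    active: Optional[str],
    cross_matter_on: bool,
    user_asked: bool,
) -> bool:
    """Hypothetical helper: may a skill working in `active` read `path`?"""
    try:
        # Resolve first so `..` segments and symlinks cannot bypass the check.
        relative = path.resolve().relative_to(matters.resolve())
    except ValueError:
        return True  # Assumption: outside matters/, e.g. the practice CLAUDE.md.
    if active is not None and relative.parts[:1] == (active,):
        return True  # Inside the active matter's own folder.
    # Any other matter (assumed to include _archived/) needs both conditions.
    return cross_matter_on and user_asked
```

The sketch does not model per-matter limits: the `## Notes on confidentiality` section of a `matter.md` can rule out cross-matter access even when the flag is `on`.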

## What this skill does not do

- **Run a conflicts check.** Conflicts are the practitioner's/firm's job; the intake captures what the user declares.
- **Enforce retention.** Closing archives a matter; it does not delete. Retention policy is out of scope.
- **Auto-route outputs.** The substantive skill decides where to write; this skill tells it *which folder* is active, not what to put in it.
- **Decide whether cross-matter is appropriate.** It reads the flag and obeys.
