---
name: policy-drafting
description: >
  Draft an employment policy with state supplements where law differs across
  the jurisdictional footprint. Use when the user says "draft a [topic]
  policy", "we need a policy on", "update our [topic] policy", or names a
  policy gap.
argument-hint: "[policy topic — e.g., 'remote work', 'parental leave', 'PTO']"
---

# /policy-drafting

1. Load `~/.claude/plugins/config/claude-for-legal/employment-legal/CLAUDE.md` → jurisdictional footprint, handbook location.
2. Use the workflow below.
3. Check each jurisdiction in the footprint for required variants, then draft the core policy.
4. Output: core policy + state supplements. Flag where law is currently shifting.

---

## Matter context

Check `## Matter workspaces` in the practice-level CLAUDE.md.

- If `Enabled` is `✗` (the default for in-house users), skip the rest of this section. Skills use practice-level context and the matter machinery is invisible.
- If enabled and there is no active matter, ask: "Which matter is this for? Run `/employment-legal:matter-workspace switch <slug>` or say `practice-level`."
- Load the active matter's `matter.md` for matter-specific context and overrides.
- Write outputs to the matter folder at `~/.claude/plugins/config/claude-for-legal/employment-legal/matters/<matter-slug>/`.
- Never read another matter's files unless `Cross-matter context` is `on`.
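
The branching above can be sketched as two small functions. This is a minimal illustration, assuming the settings have already been read into booleans. `resolve_context`, `may_read`, their return values, and the slug `example-matter` are hypothetical, not part of the plugin.

```python
from pathlib import PurePosixPath

# Kept unexpanded; a real caller would expand "~" before touching the disk.
BASE = PurePosixPath("~/.claude/plugins/config/claude-for-legal/employment-legal")

ASK = ("Which matter is this for? Run `/employment-legal:matter-workspace "
       "switch <slug>` or say `practice-level`.")


def resolve_context(enabled, active_slug):
    """Hypothetical helper: return an (action, detail) pair."""
    if not enabled:
        # Matter workspaces are off: use practice-level context only.
        return ("practice-level", None)
    if active_slug is None:
        # Enabled but no active matter: ask rather than guess.
        return ("ask", ASK)
    # Active matter: matter.md and all outputs live in this folder.
    return ("matter", BASE / "matters" / active_slug)


def may_read(slug, active_slug, cross_matter_on):
    """Hypothetical helper: allow other matters only if cross-matter is on."""
    return slug == active_slug or cross_matter_on


# "example-matter" is a made-up slug.
action, detail = resolve_context(True, "example-matter")
```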

---

## Purpose

A policy that's right for California may be wrong (or unnecessary) in Texas. This skill drafts a core policy and generates state supplements where the footprint requires different rules.

## Load context

Read `~/.claude/plugins/config/claude-for-legal/employment-legal/CLAUDE.md` for the jurisdictional footprint and the handbook's location and format.
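
One way to pull the footprint out of that file is sketched here. The plugin's template has a `## Jurisdictional footprint` heading followed by `**US states with employees:**` and `**Countries with employees:**` lines, each holding a list. The sample separates list entries with commas, and `read_footprint` is a hypothetical helper.

```python
def read_footprint(text, heading="Jurisdictional footprint"):
    """Hypothetical helper: return the states and countries under `## <heading>`."""
    labels = ("**US states with employees:**", "**Countries with employees:**")
    items, inside = [], False
    for line in text.splitlines():
        if line.startswith("## "):
            # Each level-2 heading either opens or closes the target section.
            inside = line[3:].strip().lower() == heading.lower()
        elif inside and line.startswith(labels):
            value = line.split(":**", 1)[1]
            items.extend(v.strip() for v in value.split(",") if v.strip())
    return items


# Template layout with sample values, for illustration only.
sample = """## Jurisdictional footprint
**US states with employees:** CA, TX
**Countries with employees:** US
**Remote-first or office-based:** Remote-first

## Hiring review
**When legal reviews hires:** all offers
"""
print(read_footprint(sample))  # → ['CA', 'TX', 'US']
```

An empty result most likely means the section wasn't found, which is a reason to ask rather than to draft with no supplements.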

## Workflow

### Step 1: Scope the policy

- What's the policy for? (Remote work, parental leave, social media, etc.)
- Why now? (Legal requirement, incident, growth, gap noticed)
- Who does it apply to? (All employees, certain roles, certain locations)

### Step 2: Jurisdictional scan

For each state/country in the footprint, check: does this jurisdiction have a specific rule on this topic?

**Common topics with jurisdictional variance:**

| Topic | Variance |
|---|---|
| Paid leave | State mandates (CA, NY, CO, WA, etc.) with different accrual rates, uses, carryover |
| Parental leave | State programs layer on top of FMLA (CA PFL, NY PFL, etc.) |
| Meal and rest breaks | CA is the outlier (penalty pay); most states minimal |
| Expense reimbursement | CA requires; most states don't |
| Pay transparency | Growing list of states requiring ranges in postings |
| Non-competes | See hiring-review skill — unenforceable in some states |
| Final pay | Timing varies widely |

If the topic has no jurisdictional variance (dress code, say), skip this step.
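
The scan amounts to a lookup over the footprint. This minimal sketch is seeded with three rows from the table and is not a statement of current law. `NAMED`, `scan`, and the two status labels are hypothetical.

```python
# Hypothetical seed data: states the table names for three topics.
# The table is not exhaustive, so these sets are not either.
NAMED = {
    "paid leave": {"CA", "NY", "CO", "WA"},
    "parental leave": {"CA", "NY"},
    "meal and rest breaks": {"CA"},
}


def scan(topic, footprint):
    """Hypothetical helper: give every footprint jurisdiction a status."""
    named = NAMED.get(topic.lower(), set())
    # An unlisted state is "research", never "no variance".
    return {
        state: "known variance" if state in named else "research"
        for state in footprint
    }


print(scan("Paid leave", ["CA", "TX"]))
# → {'CA': 'known variance', 'TX': 'research'}
```

Defaulting to "research" keeps a gap in the table from silently dropping a required supplement.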

### Step 3: Draft the core policy

One policy. Applies everywhere. Clear and readable — employees should understand it without a lawyer.

Structure:
- Purpose (one sentence — why this policy exists)
- Scope (who it applies to)
- The rule (what's required/permitted/prohibited)
- Process (how to request, who approves, what happens if)
- Questions (who to ask)

Avoid: "heretofore," "notwithstanding," nested exceptions. This is a handbook policy, not a contract.
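
The structure and word list above can be checked mechanically. This is a rough sketch, assuming each of the five parts is a markdown heading with the name shown. `lint_core` is a hypothetical helper, and it cannot detect nested exceptions.

```python
import re

REQUIRED = ["Purpose", "Scope", "The rule", "Process", "Questions"]
LEGALESE = ["heretofore", "notwithstanding"]


def lint_core(text):
    """Hypothetical helper: list missing sections and legalese."""
    # Assumption: each part of the structure is a markdown heading.
    found = re.findall(r"^#+[ \t]+(.+?)[ \t]*$", text, flags=re.M)
    headings = {h.lower() for h in found}
    problems = [f"missing section: {name}" for name in REQUIRED
                if name.lower() not in headings]
    # Whole-word, case-insensitive match on the terms to avoid.
    problems += [f"legalese: {word}" for word in LEGALESE
                 if re.search(rf"\b{word}\b", text, flags=re.I)]
    return problems


draft = "### Purpose\n### Scope\n### The rule\nNotwithstanding this...\n### Process\n"
print(lint_core(draft))
# → ['missing section: Questions', 'legalese: notwithstanding']
```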

### Step 4: State supplements

For each jurisdiction where the rule differs, draft a supplement:

```markdown
### [State] Supplement

Employees working in [State] are subject to the following [in addition to | instead of] the core policy:

- [Specific difference]
- [Cite the state law if helpful]
```

Keep supplements tight. Only what's different — don't repeat the core.
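
"Only what's different" is a comparison between two sets of terms. This minimal sketch assumes both can be written as dictionaries: a changed term gets "instead of", a new term gets "in addition to". `render_supplement`, "State X", and every value are hypothetical placeholders, not real law.

```python
def render_supplement(state, core, local):
    """Hypothetical helper: render only terms that differ from the core."""
    replaced = {k: v for k, v in local.items() if k in core and core[k] != v}
    added = {k: v for k, v in local.items() if k not in core}
    if not replaced and not added:
        return ""  # Nothing differs, so no supplement is needed.
    lines = [f"### {state} Supplement", ""]
    for phrase, terms in (("instead of", replaced), ("in addition to", added)):
        if terms:
            lines.append(f"Employees working in {state} are subject to the "
                         f"following {phrase} the core policy:")
            lines.append("")
            lines.extend(f"- {k}: {v}" for k, v in terms.items())
            lines.append("")
    return "\n".join(lines).rstrip() + "\n"


# Made-up terms for a made-up state.
core = {"Approval": "manager", "Carryover": "none"}
local = {"Approval": "manager", "Carryover": "allowed", "Notice": "written"}
supplement = render_supplement("State X", core, local)
print(supplement)
```

The shared "Approval" term stays out of the supplement, so a later change to it only has to be made in the core.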

### Step 5: Cross-check

- Does this policy conflict with anything already in the handbook?
- Does it promise more than the company intends to deliver? (A policy is a promise — courts hold employers to handbook promises.)
- Does it inadvertently create a contract? (Some states treat handbook policies as contractual — include the standard "this is not a contract" language if the handbook doesn't already.)
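
A keyword pass can surface candidates for the last two questions, though it can't answer them or spot conflicts with the handbook. In this rough sketch the phrase list is an assumption and `cross_check` is a hypothetical helper.

```python
import re

# Assumed, non-exhaustive list of phrases that can read as promises.
PROMISE = re.compile(r"\b(will always|guarantee[sd]?|entitled to|permanent)\b", re.I)
DISCLAIMER = re.compile(r"not\s+a\s+contract", re.I)


def cross_check(policy, handbook):
    """Hypothetical helper: return flags for a human reviewer."""
    flags = [f"possible promise: {m.group(0).lower()}"
             for m in PROMISE.finditer(policy)]
    # The disclaimer may appear in either document.
    if not (DISCLAIMER.search(policy) or DISCLAIMER.search(handbook)):
        flags.append("no 'not a contract' language")
    return flags


print(cross_check("Requests will always be approved.", "Welcome aboard."))
# → ['possible promise: will always', "no 'not a contract' language"]
```

An empty list means only that these patterns didn't match. It does not clear the policy.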

## Output

```markdown
# [Policy Name]

## Core Policy

[Full text]

## State Supplements

### [State 1]
[Supplement]

### [State 2]
[Supplement]

---

## Drafting Notes (internal — remove before handbook insertion)

- **Jurisdictional scan:** [which states checked, which have variance]
- **Conflicts with existing handbook:** [none | list]
- **Law currently shifting:** [any state where this is in flux]
- **Review cadence:** [when to revisit — annual, or when X happens]
```

> **Draft, not a policy in effect.** This is a drafting aid for attorney review, not a policy you can publish. Publishing a handbook policy has legal consequences — in several states it can bind the company as a contractual promise, and wage/leave/accommodation policies are routinely read against the employer. A licensed attorney, solicitor, barrister, or other authorised legal professional in your jurisdiction reviews, edits as needed, and takes professional responsibility before the policy is rolled out. Do not publish or distribute this draft unreviewed.
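
Once the draft has been reviewed, the internal notes still have to come out before handbook insertion. A minimal sketch, assuming the notes are the last section and follow a `---` rule as in the template; `strip_notes` and the sample text are hypothetical.

```python
import re

# Assumption: the notes come last, right after a "---" rule.
NOTES = re.compile(r"\n---\s*\n## Drafting Notes.*\Z", re.S)


def strip_notes(draft):
    """Hypothetical helper: drop the internal notes section."""
    cleaned, count = NOTES.subn("", draft)
    if count == 0:
        # Fail loudly: the notes may be present under a different layout.
        raise ValueError("Drafting Notes section not found")
    return cleaned.rstrip() + "\n"


reviewed = "# PTO\n\nCore text.\n\n---\n\n## Drafting Notes (internal)\n\n- Checked: CA\n"
print(repr(strip_notes(reviewed)))  # → '# PTO\n\nCore text.\n'
```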

## Handoff

Once the policy is approved, hand it to the handbook-updates skill, which diffs it against the current handbook and flags what changes.
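
For a sense of what that diff might look like, here is a line-level sketch using Python's `difflib`. It is a stand-in, not how handbook-updates necessarily works; `diff_policy` and the sample text are hypothetical.

```python
import difflib


def diff_policy(current, approved):
    """Hypothetical helper: unified diff of handbook text vs. approved text."""
    return list(difflib.unified_diff(
        current.splitlines(), approved.splitlines(),
        fromfile="handbook", tofile="approved", lineterm="",
    ))


# Made-up text. Lines starting with "-" leave; lines starting with "+" arrive.
changes = diff_policy("Ask HR.\nNo carryover.", "Ask HR.\nCarryover allowed.")
print("\n".join(changes))
```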

## What this skill does not do

- Approve the policy. It drafts; a human approves.
- Roll out the policy. Communication to employees is an HR workflow.
- Cover every jurisdiction on earth. It checks only the ones in the footprint; if the footprint expands, re-run it.
