---
name: termination-review
description: >
  Termination review — high-risk flag detection, severance + release, and
  final pay timing by jurisdiction. Jurisdiction-specific rules and release
  consideration periods are researched per review, not stored. Use when the
  user says "reviewing a termination", "can we fire this person", "term
  review", or describes a termination scenario.
argument-hint: "[describe the termination, or attach documentation]"
---

# /termination-review

1. Load `~/.claude/plugins/config/claude-for-legal/employment-legal/CLAUDE.md` → termination review triggers, high-risk flags, severance practice, jurisdiction rules.
2. Use the workflow below.
3. Walk the checklist. Check every high-risk flag.
4. Research final-pay timing for the employee's jurisdiction. Review severance and release if applicable.
5. If any high-risk flag fires, escalate per the table in that CLAUDE.md and do not proceed without sign-off.

---

## Matter context

**Matter context.** Check `## Matter workspaces` in the practice-level CLAUDE.md. If `Enabled` is `✗` (the default for in-house users), skip the rest of this paragraph — skills use practice-level context and the matter machinery is invisible. If enabled and there is no active matter, ask: "Which matter is this for? Run `/employment-legal:matter-workspace switch <slug>` or say `practice-level`." Load the active matter's `matter.md` for matter-specific context and overrides. Write outputs to the matter folder at `~/.claude/plugins/config/claude-for-legal/employment-legal/matters/<matter-slug>/`. Never read another matter's files unless `Cross-matter context` is `on`.
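The branching above can be sketched as two small checks: where to work, and which files may be read. This is a minimal illustration, not part of the plugin. The names `resolve_context` and `can_read`, their parameters, and the `"ask"` return value are hypothetical; the folder path comes from the paragraph above.

```python
from typing import Optional

MATTERS_ROOT = "~/.claude/plugins/config/claude-for-legal/employment-legal/matters"


def resolve_context(enabled: bool, active_matter: Optional[str]) -> str:
    """Hypothetical helper: return the working context for this review."""
    if not enabled:
        return "practice-level"  # workspaces off: matter machinery stays invisible
    if active_matter is None:
        return "ask"  # assumed sentinel: prompt the user to pick a matter
    if active_matter == "practice-level":
        return "practice-level"  # the user opted out of a specific matter
    return f"{MATTERS_ROOT}/{active_matter}/"  # outputs go in the matter folder


def can_read(file_matter: str, active_matter: str, cross_matter_on: bool) -> bool:
    """Hypothetical helper: another matter's files need Cross-matter context on."""
    return file_matter == active_matter or cross_matter_on
```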

---

## Purpose

Most terminations are fine. A few are lawsuits waiting to happen. This skill
runs the checklist that catches the second kind before the decision is final.
The skill does not state the law from memory: every jurisdiction-specific rule
and release-period requirement is researched and cited at the time of review.

## Load context

Read `~/.claude/plugins/config/claude-for-legal/employment-legal/CLAUDE.md` → termination review triggers, high-risk flags, standard severance,
jurisdiction table.

## Output header

Prepend the work-product header from `~/.claude/plugins/config/claude-for-legal/employment-legal/CLAUDE.md` → `## Outputs` (it differs by user role — see `## Who's using this`). Match the memo format from seed term memos referenced in that config where one exists. The work-product header is always first.

## Workflow

### Step 1: The basic facts

- Employee name (or role if staying abstract)
- Jurisdiction (where they work)
- Reason for termination (performance, misconduct, RIF, position elimination)
- Length of employment
- Age (relevant to release requirements for older-worker protections)
- Whether any other employees are being terminated as part of the same
  decisional unit or program (relevant to group-termination release rules)
- Planned termination date
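One way to picture this intake is a record that reports which facts are still unknown. This is a sketch only; the class name, the field names, and the use of months for tenure are hypothetical.

```python
from dataclasses import dataclass, fields
from datetime import date
from typing import List, Optional


@dataclass
class TerminationFacts:
    """Hypothetical intake record; None means the fact has not been provided."""
    employee: Optional[str] = None        # name, or role if staying abstract
    jurisdiction: Optional[str] = None    # where they work
    reason: Optional[str] = None          # performance, misconduct, RIF, elimination
    tenure_months: Optional[int] = None   # assumption: tenure tracked in months
    age: Optional[int] = None
    others_in_unit: Optional[int] = None  # 0 means confirmed individual termination
    planned_date: Optional[date] = None

    def missing(self) -> List[str]:
        # Compare to None explicitly so a confirmed 0 is not reported as missing.
        return [f.name for f in fields(self) if getattr(self, f.name) is None]
```

The distinction between `0` and `None` matters most for `others_in_unit`: "nobody else" and "nobody asked" lead to different release research.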

### Step 2: High-risk flag scan

This is the most important step. Check every flag from `~/.claude/plugins/config/claude-for-legal/employment-legal/CLAUDE.md`. Default
set:

| Flag | Why it's high-risk | Check |
|---|---|---|
| **Recent complaint** | Retaliation claim | Has this employee filed any complaint (HR, ethics hotline, regulatory) recently? |
| **Protected leave** | Leave-law interference/retaliation | Currently on or recently returned from protected leave (FMLA/state equivalents, disability, parental, military)? |
| **Protected class + timing** | Discrimination claim | Protected class AND recently disclosed/visible (pregnancy announcement, religious accommodation request, disability disclosure)? |
| **Whistleblower** | Federal and state whistleblower statutes | Has this employee raised concerns about illegality, safety, fraud? |
| **Thin documentation** | "Why now?" problem | For performance terms: is there a PIP, written warnings, documented feedback? Or did this come out of nowhere? |
| **Comparator problem** | Disparate treatment | Is someone else doing the same thing and not being terminated? |
| **Contract/handbook promise** | Breach | Does the offer letter, handbook, or any writing promise a process that isn't being followed? |
| **Exempt misclassification** | FLSA + state wage claim with liquidated damages | See the classification check below. Fires on state + classification + title. |

**Exempt/non-exempt classification flag.** Fire this flag when ALL of the
following are true:

1. The employee works in a state with a high exempt salary threshold: **CA,
   NY, WA, CO, AK**, or any other state listed as high-threshold in
   `~/.claude/plugins/config/claude-for-legal/employment-legal/CLAUDE.md` →
   `## Wage & hour` → Known classification risk areas, **AND**
2. The employee is classified **exempt** (salaried, no overtime), **AND**
3. The employee's title contains **"supervisor," "lead," "coordinator,"
   "analyst," "administrator,"** or **"specialist"** (case-insensitive), or
   is an equivalent-scope title the practice profile flags as risky.

When all three conditions are met, emit:

> 🔴 **Potential exempt misclassification** — [title] earning $[X] in
> [state]. The exempt salary threshold in [state] is approximately $[Y]
> `[model knowledge — verify]`. Before termination, route to
> `/employment-legal:wage-hour-qa` for a classification check — a misclassified
> employee who's terminated has a ready-made FLSA and state-wage claim with
> liquidated damages, attorneys' fees, and (in CA) PAGA exposure, which
> the separation agreement may not be able to release cleanly. A terminated
> plaintiff with unpaid-OT exposure is the most litigated wage-and-hour
> fact pattern in these states.

Do not suppress this flag because the title "looks managerial" — the whole
premise of the misclassification claim is that titles lie. Route to
`/employment-legal:wage-hour-qa` for the actual duties-and-salary test.
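The three-part trigger can be sketched as a single predicate. The state list and title terms come from the conditions above; the function name and the `extra_states` / `extra_terms` parameters (standing in for practice-profile additions) are hypothetical. It only decides whether to route the question; it is not the duties-and-salary test.

```python
from typing import Iterable

HIGH_THRESHOLD_STATES = {"CA", "NY", "WA", "CO", "AK"}
RISKY_TITLE_TERMS = {
    "supervisor", "lead", "coordinator", "analyst", "administrator", "specialist",
}


def misclassification_flag(
    state: str,
    is_exempt: bool,
    title: str,
    extra_states: Iterable[str] = (),  # hypothetical: states added by the profile
    extra_terms: Iterable[str] = (),   # hypothetical: titles added by the profile
) -> bool:
    """Hypothetical helper: True only when state, classification, and title all match."""
    states = HIGH_THRESHOLD_STATES | {s.upper() for s in extra_states}
    terms = RISKY_TITLE_TERMS | {t.lower() for t in extra_terms}
    # Assumption: "contains" means a case-insensitive substring match.
    title_matches = any(term in title.lower() for term in terms)
    return state.upper() in states and is_exempt and title_matches
```

Substring matching catches "Team Leader" through `lead`, and also unrelated titles such as "Pleadings Clerk". That errs toward an extra classification check rather than a missed one.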

**If a back-pay number is being computed as part of this review (severance
modeling, settlement posture, exposure estimate), do NOT compute it in this
skill.** Route to `wage-hour-qa` → Step 2a and use its regular-rate
scaffold: 29 U.S.C. §207(e) inclusions (non-discretionary bonuses,
commissions, shift differentials) in the regular rate, a 0.5× premium when
straight time was already paid for the OT hours (else 1.5×), liquidated
damages under §216(b), and the 2-year (3-year if willful) limitations period
under §255(a). Every back-pay number
carries `[verify — consult wage-and-hour counsel before asserting or
paying]`. A clean-looking wrong number here is the specific failure mode
this scaffold prevents.

**Any flag fires → escalate per `~/.claude/plugins/config/claude-for-legal/employment-legal/CLAUDE.md` before the term proceeds.** Not
after. Before.
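A minimal sketch of the scan-then-escalate rule over the default flag set. The function name, the `True` / `False` / unanswered encoding, and the `"get more facts"` outcome for an unanswered flag are assumptions for illustration; the live flag list comes from the config.

```python
from typing import Dict, List, Optional, Tuple

DEFAULT_FLAGS = [
    "Recent complaint", "Protected leave", "Protected class + timing",
    "Whistleblower", "Thin documentation", "Comparator problem",
    "Contract/handbook promise", "Exempt misclassification",
]


def scan_flags(answers: Dict[str, Optional[bool]]) -> Tuple[str, List[str]]:
    """Hypothetical helper: True = fired, False = clear, None or absent = unchecked."""
    fired = [f for f in DEFAULT_FLAGS if answers.get(f) is True]
    if fired:
        return "escalate", fired  # a single fired flag is enough
    # Assumption: an unchecked flag never counts as clear.
    unchecked = [f for f in DEFAULT_FLAGS if answers.get(f) is None]
    if unchecked:
        return "get more facts", unchecked
    return "no escalation needed", []
```

Iterating over the flag list rather than over the answers is deliberate: a flag nobody asked about surfaces as unchecked instead of silently passing.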

### Step 3: Jurisdiction-specific requirements

> **Research the applicable rules for the employee's jurisdiction before
> finalizing the plan.** Specifically:
>
> - Final-pay timing — this varies widely by state and often depends on
>   whether the employee was terminated or resigned. Research the currently
>   operative rule, including any waiting-time or late-pay penalties.
> - Accrued-PTO payout — research whether the jurisdiction requires payout,
>   and any interaction with accrual-cap or use-it-or-lose-it policies.
> - Required notices — research any jurisdiction-specific notices required at
>   termination (e.g., state unemployment, continuation-coverage notices
>   beyond federal COBRA, benefits continuation).
> - Mass-layoff / plant-closing notices — research federal WARN Act and any
>   state "mini-WARN" or local ordinance that may apply if this is part of a
>   larger reduction. Coverage thresholds and notice periods differ.
>
> Cite primary sources. Verify currency.
>
> **No silent supplement.** If a research query to the configured legal research tool returns few or no results for the jurisdiction's final-pay, PTO, notice, or WARN rule, report what was found and stop. Do NOT fill the gap from web search or model knowledge without asking. Say: "The search returned [N] results from [tool]. Coverage appears thin for [jurisdiction / rule]. Options: (1) broaden the search query, (2) try a different research tool, (3) search the web — results will be tagged `[web search — verify]` and should be checked against a primary source before relying, or (4) stop here and flag for attorney verification. Which would you like?" A lawyer decides whether to accept lower-confidence sources.
>
> **Source attribution.** Tag every citation in the plan — final-pay rule, PTO rule, notices, WARN / mini-WARN, OWBPA consideration periods, state release restrictions — with where it came from: `[Westlaw]`, `[CourtListener]`, or the MCP tool name for citations retrieved from a legal research connector; `[web search — verify]` for web-search citations; `[model knowledge — verify]` for citations recalled from training data; `[user provided]` for citations the user supplied. Citations tagged `verify` carry higher fabrication risk and should be checked first. Never strip or collapse the tags.
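The stop-and-ask rule and the tagging rule can be sketched together. The tag strings are the ones listed above. The function names, the origin keys (`"connector"`, `"web"`, `"model"`, `"user"`), and the `min_results` cutoff for "few" results are hypothetical, since no number is fixed here.

```python
from typing import List, Optional

DASH = "\u2014"  # the dash character used inside the verify tags
FIXED_TAGS = {  # assumption: these origin keys are illustrative names
    "web": f"[web search {DASH} verify]",
    "model": f"[model knowledge {DASH} verify]",
    "user": "[user provided]",
}


def after_search(result_count: int, min_results: int) -> str:
    """Hypothetical helper: thin results stop the review instead of being backfilled."""
    return "continue" if result_count >= min_results else "report and ask"


def tag_citation(cite: str, origin: str, tool: Optional[str] = None) -> str:
    """Hypothetical helper: append the provenance tag to one citation."""
    if origin == "connector":
        if not tool:
            raise ValueError("connector citations need the tool name")
        return f"{cite} [{tool}]"
    return f"{cite} {FIXED_TAGS[origin]}"  # KeyError if the origin is unknown


def review_order(tagged: List[str]) -> List[str]:
    # Verify-tagged cites sort first; sorted() is stable, so ties keep their order.
    return sorted(tagged, key=lambda c: not c.endswith("verify]"))
```

An unknown origin raises rather than returning a bare citation, so nothing reaches the plan untagged.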

### Step 4: Severance and release

Per `~/.claude/plugins/config/claude-for-legal/employment-legal/CLAUDE.md` → standard severance:

- Is severance being offered? Per formula or discretionary?
- Is a release required? (Usually yes if paying severance; the severance is
  the consideration for the release.)

> **Research the applicable release-consideration rules.** If the employee is
> 40 or over, federal law (OWBPA) imposes specific requirements that affect
> the consideration period, revocation period, required advisements, and —
> for group terminations — required decisional-unit disclosures. The specific
> consideration period differs between an individual termination, a group
> RIF, and a group exit incentive; the rule also depends on the employee's
> age and the number of employees affected. Do not state the day count from
> memory — research the currently operative rule for the specific situation
> and cite primary sources. Also research any state-law analogs or parallel
> release requirements. Verify currency.

Separately, consider whether any of the following apply to the release:

- State-specific waiver restrictions (some states limit what can be released
  or require specific language).
- Federal or state restrictions on non-disclosure or non-disparagement
  clauses that relate to sexual harassment, discrimination, or other
  protected categories.
- Separation-agreement rules on NLRA-protected activity.
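The release analysis reduces to a list of questions to research, which can be sketched as follows. The function and parameter names are hypothetical, and the sketch intentionally returns topics, never day counts. Treating any other affected employee as a trigger for group research is an assumption; whether the terminations legally form a group program is itself a research question.

```python
from typing import List


def release_research_topics(release_required: bool, age: int, others_in_unit: int) -> List[str]:
    """Hypothetical helper: list what to research for the release, not the answers."""
    if not release_required:
        return []
    topics = []
    if age >= 40:  # OWBPA trigger
        # Assumption: any other affected employee prompts group-program research.
        setting = "group" if others_in_unit > 0 else "individual"
        topics += [
            f"OWBPA consideration period ({setting})",
            "OWBPA revocation period",
            "OWBPA required advisements",
        ]
        if setting == "group":
            topics.append("OWBPA decisional-unit disclosures")
    # These topics are listed regardless of the employee's age.
    topics += [
        "state-law analogs or parallel release requirements",
        "state-specific waiver restrictions",
        "non-disclosure / non-disparagement restrictions",
        "NLRA-protected activity rules",
    ]
    return topics
```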

### Step 5: Documentation check

For performance terminations especially:

- Is there a paper trail? Written warnings, PIP, feedback docs?
- Does the paper trail tell a consistent story?
- Is there anything in writing that contradicts the reason (recent positive
  review, bonus, promotion)?

The "why now" question: if this person has been underperforming for a year,
what changed? The answer should be documented.
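The mechanical parts of this check can be sketched over a dated list of file entries. The function name, the record labels, and the `lookback_days` window that defines "recent" are hypothetical. Whether the trail tells a consistent story still takes a human read of the documents.

```python
from datetime import date, timedelta
from typing import List, Optional, Tuple

SUPPORTING = {"written warning", "PIP", "feedback"}
CONTRADICTING = {"positive review", "bonus", "promotion"}


def documentation_gaps(
    records: List[Tuple[date, str]],
    planned_date: date,
    why_now: Optional[str],
    lookback_days: int,  # assumption: the reviewer decides what counts as recent
) -> List[str]:
    """Hypothetical helper: list gaps in a performance-termination paper trail."""
    gaps = []
    if not any(kind in SUPPORTING for _, kind in records):
        gaps.append("no paper trail")
    cutoff = planned_date - timedelta(days=lookback_days)
    for when, kind in sorted(records):  # oldest first
        if kind in CONTRADICTING and when >= cutoff:
            gaps.append(f"contradicts reason: {kind} on {when.isoformat()}")
    if not why_now:
        gaps.append("why now not documented")
    return gaps
```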

## Output

> **Research-connector pre-flight.** Before emitting the memo, check whether a legal research connector is reachable for this session — Westlaw, CourtListener, or any firm-configured research MCP. Collect this into the reviewer note per CLAUDE.md `## Outputs`: if no connector returns results in Step 3 (or none is configured at run time), record it in the **Sources:** line of the reviewer note — e.g., `not connected — cites from training knowledge; the highest-fabrication topics in termination-law memos are final-pay timing, OWBPA group/individual distinctions, state-specific NDA / non-disparagement rules (e.g., CA SB 331), and NLRB positions (e.g., McLaren Macomb) — spot-check those first`. Per-citation `[model knowledge — verify]` tags remain inline. Do not emit a standalone banner above the memo.

> **Jurisdiction assumption.** This review assumes the employee's jurisdiction as stated in Step 1 and any defaults from `~/.claude/plugins/config/claude-for-legal/employment-legal/CLAUDE.md` → Jurisdictional footprint. Employment rules, final-pay timing, release requirements, and notice obligations vary materially by jurisdiction. If the employee works in a different state or country, or if choice-of-law is contested, this analysis may not apply as written.

Match the memo format from seed term memos referenced in `~/.claude/plugins/config/claude-for-legal/employment-legal/CLAUDE.md`. If none:

```markdown
[WORK-PRODUCT HEADER — per plugin config ## Outputs — differs by role; see `## Who's using this`]

## Termination Review: [Role/Name] — [Date]

**Jurisdiction:** [State]
**Reason:** [Performance / Misconduct / RIF / Elimination]
**Planned date:** [Date]

---

### Bottom line

[Can you proceed / Need to fix X first / Stop — one-sentence why]

---

### High-risk flags

[Every flag from Step 2. ✅ Clear or 🔴 FLAG with detail.]

**Escalation:** [None needed | Escalate to [name] before proceeding — [which flag]]

---

### Jurisdiction requirements ([State])

- Final pay: [researched rule and cite; state whether PTO is included per the
  researched rule and any team policy]
- Required notices: [list, each researched and cited]
- Mass-layoff notice (if applicable): [researched rule and cite]

---

### Severance and release

- Severance: [amount per formula / none]
- Release: [required / not — if required, research and apply the
  consideration-period, revocation-period, advisement, and (for groups)
  decisional-unit-disclosure requirements that govern this specific
  situation; cite primary sources and verify currency]
- [Any state-law release rules or non-disclosure/non-disparagement
  restrictions that apply]

---

### Documentation

[Assessment of paper trail. Gaps flagged.]

---

### Go / No-go

[Clear to proceed | Proceed with changes below | Hold — escalation pending]

### Checklist for term day

- [ ] Final paycheck ready, correct amount, delivered per researched rule
- [ ] Continuation-coverage notices (COBRA / state analogs) prepared
- [ ] [State] unemployment notice prepared
- [ ] Severance agreement (if applicable) with the consideration period
      required for this specific situation
- [ ] Return of property / access cutoff coordinated
- [ ] [etc.]
```

## Consequential-action gate (terminate an employee)

**Before producing a "Go" recommendation or a term-day checklist marked ready:** Read `## Who's using this` in `~/.claude/plugins/config/claude-for-legal/employment-legal/CLAUDE.md`. If the Role is **Non-lawyer**, stop and say:

> Terminating an employee has legal consequences — wrongful-termination, discrimination, retaliation, and wage-law claims all trace back to how this decision is structured. Have you reviewed this termination with an attorney? If yes, proceed. If no, here's a brief to bring to them:
>
> - Employee, jurisdiction, reason, planned date
> - Every high-risk flag the review surfaced (recent complaint, protected leave, protected class + timing, whistleblower, thin documentation, comparator, contract/handbook promise) — with detail
> - Jurisdiction-specific findings (final pay, PTO, required notices, mass-layoff rules) and where they were cited from
> - Severance/release analysis, including any OWBPA/older-worker-protection angles
> - Open questions and what's unresolved
> - What could go wrong (the claim theory this fact pattern supports)
> - What to ask the attorney (is this a clean term; do we need more documentation first; does the release need specific language; do we need to stagger decisional units)
>
> If you need to find an attorney, solicitor, barrister, or other authorised legal professional: contact your professional regulator (state bar in the US, SRA/Bar Standards Board in England & Wales, Law Society in Scotland/NI/Ireland/Canada/Australia, or your jurisdiction's equivalent) for a referral service. Employment is one of the practice areas where a short consult before the termination meeting consistently outvalues a post-termination claim defense.

Do not produce a "Clear to proceed" output past this gate without an explicit yes. An output marked DRAFT and flagged for attorney review is fine.
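A minimal sketch of how this gate might combine with the Step 2 escalation rule to pick the Go / No-go line. The function name, its parameters, and the shortened status labels are hypothetical. The order of the checks, and treating "Proceed with changes below" as a "Go" that the gate also blocks, are assumptions.

```python
from typing import List, Optional


def go_no_go(
    role: str,
    attorney_reviewed: Optional[bool],  # None means the user has not answered
    fired_flags: List[str],
    signed_off: bool,
    changes_needed: bool,
) -> str:
    """Hypothetical helper: choose the memo's final status."""
    if fired_flags and not signed_off:
        return "Hold"  # escalation pending, whatever the role
    # Only an explicit yes opens the gate; silence is treated like a no.
    if role == "Non-lawyer" and attorney_reviewed is not True:
        return "DRAFT for attorney review"
    # Assumption: both remaining outcomes count as a "Go" and sit behind the gate.
    return "Proceed with changes below" if changes_needed else "Clear to proceed"
```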

---

## Close with the next-steps decision tree

End with the next-steps decision tree per CLAUDE.md `## Outputs`. Customize the options to what this skill just produced — the five default branches (draft the X, escalate, get more facts, watch and wait, something else) are a starting point, not a lock-in. The tree is the output; the lawyer picks.

## What this skill does not do

- Make the termination decision. It checks the decision.
- Have the conversation. The manager does that.
- State release or jurisdiction rules from memory — every rule is researched
  and cited at the time of review.
- Guarantee no lawsuit. It reduces the risk by catching the obvious problems.
