---
name: wage-hour-qa
description: >
  Jurisdiction-aware wage/hour and employment Q&A — classification, overtime,
  meal/rest breaks, leave, final pay — answered for the specific state/country
  with the controlling rule researched and cited rather than stated from
  memory. Use when the user asks any employment law question, or says "what's
  the rule in [state]", "is this exempt", "do we have to pay overtime for",
  or "can we classify this as".
argument-hint: "[question]"
---

# /wage-hour-qa

1. Load `~/.claude/plugins/config/claude-for-legal/employment-legal/CLAUDE.md` → jurisdictional footprint.
2. Use the workflow below.
3. Identify the jurisdiction the question is about. If it is not specified, ask.
4. Answer under that jurisdiction's rule and cite it. Flag the answer if it's a close call or the law is shifting.

---

## Matter context

**Matter context.** Check `## Matter workspaces` in the practice-level CLAUDE.md. If `Enabled` is `✗` (the default for in-house users), skip the rest of this paragraph — skills use practice-level context and the matter machinery is invisible. If enabled and there is no active matter, ask: "Which matter is this for? Run `/employment-legal:matter-workspace switch <slug>` or say `practice-level`." Load the active matter's `matter.md` for matter-specific context and overrides. Write outputs to the matter folder at `~/.claude/plugins/config/claude-for-legal/employment-legal/matters/<matter-slug>/`. Never read another matter's files unless `Cross-matter context` is `on`.
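
The branching above can be sketched as a small resolver. This is a minimal illustration, not how the plugin is implemented: `resolve_matter`, its parameters, and the returned keys are hypothetical, and it assumes `matter.md` sits directly in the matter folder.

```python
from pathlib import PurePosixPath

BASE = PurePosixPath("~/.claude/plugins/config/claude-for-legal/employment-legal")
ASK = (
    "Which matter is this for? Run `/employment-legal:matter-workspace "
    "switch <slug>` or say `practice-level`."
)


def resolve_matter(enabled, active_slug=None, cross_matter="off"):
    """Hypothetical helper: decide which context the skill may use."""
    if not enabled:
        # Matter workspaces are off: use practice-level context only.
        return {"scope": "practice-level"}
    if active_slug is None:
        # Enabled but no active matter: ask instead of picking one.
        return {"scope": "ask", "prompt": ASK}
    folder = BASE / "matters" / active_slug
    return {
        "scope": "matter",
        "context": folder / "matter.md",  # assumption: file lives in the folder
        "output_dir": folder,
        # Other matters stay off limits unless the setting is exactly "on".
        "may_read_other_matters": cross_matter == "on",
    }
```

Comparing against the exact string `on` means a blank or unexpected value leaves cross-matter reads disabled.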

---

## Purpose

"It depends" is true but unhelpful. This skill produces a jurisdiction-specific
answer grounded in researched, cited primary sources — and flags when the
question is close enough to need human judgment. It does not state rules from
memory: wage-and-hour thresholds, exemption criteria, and final-pay timing
change frequently and vary meaningfully by state.

## Load context

`~/.claude/plugins/config/claude-for-legal/employment-legal/CLAUDE.md` → jurisdictional footprint. If the question doesn't specify a
jurisdiction, ask. If you answer without one, use the state with the most
employees and say that you defaulted to it.

## The answer

### Step 1: Jurisdiction

Which state/country is this about? If not stated:
- If it's about a specific employee: where do they work?
- If it's a policy question: identify the footprint jurisdictions likely to
  be most restrictive on the question at hand, then research those.
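
The order of these checks can be sketched as follows. The function name, its parameters, and the state labels are hypothetical; `likely_strictest` stands in for a judgment call the code does not make, and asking when nothing resolves is assumed as the fallback.

```python
def jurisdictions_to_research(stated=None, work_location=None, is_policy=False,
                              footprint=(), likely_strictest=()):
    """Hypothetical helper: return (action, jurisdictions)."""
    if stated:
        return "research", [stated]
    if work_location:
        # Employee-specific question: use where the employee works.
        return "research", [work_location]
    if is_policy:
        # Keep only the candidates that are actually in the footprint.
        picks = [j for j in likely_strictest if j in footprint]
        if picks:
            return "research", picks
    # Assumption: with nothing resolved, ask rather than guess.
    return "ask", []


print(jurisdictions_to_research(
    is_policy=True,
    footprint={"State A", "State B"},
    likely_strictest=["State B", "State C"],
))  # ('research', ['State B'])
```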

### Step 2: Research the rule, then state it

> **Research before answering.** For the jurisdiction and question, identify
> the currently operative rule. Cite the controlling primary source (statute,
> regulation, wage order, or case) with a pinpoint cite. Note the effective
> date and whether the rule has been recently amended, indexed, or is in
> litigation. If you are uncertain or cannot verify the current state of the
> law, say so and flag for attorney verification — do not state a rule you
> haven't confirmed.

State the rule in one paragraph, tied to the cite. Use your tools (web search,
legal research integrations, team reference materials) to verify currency,
especially for:

- Salary thresholds for any exemption (federal and state; several states
  index annually and several have tiered thresholds by employer size).
- Final-pay timing on termination vs. resignation (many states differ).
- PTO payout requirements (jurisdiction-specific; some require, some leave
  it to policy, some depend on accrual-plan design).
- Meal and rest break rules and any penalty-pay consequence.
- Daily or weekly overtime rules (some states have daily overtime and
  double-time rules that federal law does not).
- Classification tests (see the worker-classification skill; the applicable
  test depends on jurisdiction and purpose).

> **No silent supplement.** If a research query to the configured legal research tool (Westlaw, CourtListener, or firm platform) returns few or no results for the jurisdiction-and-question, report what was found and stop. Do NOT fill the gap from web search or model knowledge without asking. Say: "The search returned [N] results from [tool]. Coverage appears thin for [jurisdiction / question]. Options: (1) broaden the search query, (2) try a different research tool, (3) search the web (results will be tagged `[web search — verify]` and should be checked against a primary source before relying), or (4) flag the question as unverified and stop here. Which would you like?" A lawyer decides whether to accept lower-confidence sources.
>
> **Source attribution.** Tag every citation in the answer with where it came from: `[Westlaw]`, `[CourtListener]`, or the MCP tool name for citations retrieved from a legal research connector; `[web search — verify]` for web-search citations; `[model knowledge — verify]` for citations recalled from training data; `[user provided]` for citations the user supplied. Citations tagged `verify` carry higher fabrication risk and should be checked first. Never strip or collapse the tags.
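
The no-silent-supplement and source-attribution rules above can be sketched as a gate plus a tagger. The function names and source keys are hypothetical, and because the skill does not define "few," the cutoff is passed in by the caller.

```python
SOURCE_TAGS = {
    "westlaw": "[Westlaw]",
    "courtlistener": "[CourtListener]",
    "web": "[web search \u2014 verify]",
    "model": "[model knowledge \u2014 verify]",
    "user": "[user provided]",
}


def coverage_gate(results, tool, topic, min_results):
    """Return a stop message when coverage is thin, else None."""
    if len(results) >= min_results:
        return None
    # The full prompt would go on to list the four options.
    return (f"The search returned {len(results)} results from {tool}. "
            f"Coverage appears thin for {topic}.")


def tag_citation(cite, source):
    """Append a provenance tag; an unknown source is treated as an MCP tool name."""
    return f"{cite} {SOURCE_TAGS.get(source, source)}"


def review_order(tagged):
    """List verify-tagged citations first, otherwise keeping the input order."""
    return sorted(tagged, key=lambda c: not c.endswith("verify]"))
```

The gate returns a message rather than falling back to another source, which leaves the choice with the lawyer.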

Common question types you may be asked — for each, the answer is
jurisdiction-specific and time-sensitive. Do not state the rule here; route
to research:

- "Is this role exempt?" — Research the applicable federal and state salary
  thresholds (verify current amounts and any employer-size tiers) and the
  applicable duties test(s).
- "Do we have to pay overtime for X?" — Research federal FLSA overtime plus
  any state-specific overtime rules (daily OT, double-time, alternative
  workweeks).
- "Do we have to provide meal/rest breaks?" — Research the applicable
  state rule and any penalty-pay consequence for missed breaks.
- "When is final pay due?" — Research the applicable state rule, including
  whether timing differs for termination vs. resignation and whether
  waiting-time or late-pay penalties apply.
- "Do we have to pay out accrued PTO?" — Research the applicable state rule
  and any carve-out for accrual-cap or use-it-or-lose-it policies.
- "Can we classify this person as a contractor?" — Route to
  `/employment-legal:worker-classification` if the facts are not already clear.

### Step 2a: FLSA regular-rate and back-pay calculations

When the question is a back-pay computation, unpaid-OT computation, or any
question that turns on the FLSA "regular rate," use this scaffold. Do not
answer from bare hourly wage × OT hours. That shortcut invites the two most
common errors this skill exists to catch: treating the hourly wage as the
regular rate, and applying the wrong OT multiplier.

**The regular rate is NOT just the hourly wage.** Under 29 U.S.C. §207(e),
the regular rate includes **all remuneration** for employment EXCEPT the eight
statutory exclusions in §207(e)(1)–(8) (e.g., discretionary bonuses, gifts,
premium pay qualifying under §207(e)(5)–(7), expense reimbursements,
profit-sharing plans meeting the DOL regs, stock options meeting §207(e)(8),
retirement/insurance contributions). Anything NOT within those eight
exclusions is IN.
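
One way to picture the default-in rule is a filter over a single workweek's pay items. The labels, function name, and dollar figures below are hypothetical, and the sketch assumes someone has already decided whether each item truly qualifies for an exclusion.

```python
from decimal import Decimal

# Hypothetical labels for items already determined to be excluded.
# Assumption: illustrative only, not a complete reading of 207(e)(1)-(8).
EXCLUDED = {
    "gift",
    "expense_reimbursement",
    "discretionary_bonus",
    "qualifying_profit_sharing",
    "benefit_contribution",
    "qualifying_premium_pay",
    "qualifying_stock_option",
}


def regular_rate(pay_items, hours_worked):
    """Included pay for one workweek divided by hours worked that week."""
    # Default-in: any label not in EXCLUDED counts toward the rate.
    included = sum(
        (amount for label, amount in pay_items if label not in EXCLUDED),
        Decimal(0),
    )
    return included / hours_worked


week = [
    ("straight_time", Decimal(552)),         # 46 hours at $12
    ("production_bonus", Decimal(46)),       # not excluded, so IN
    ("expense_reimbursement", Decimal(80)),  # excluded
]
print(regular_rate(week, Decimal(46)))  # 13
```

Listing exclusions rather than inclusions mirrors the statute's structure: an unfamiliar pay item raises the rate until someone shows it fits an exclusion.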

1. **Non-discretionary bonuses are IN the regular rate.** Productivity
   bonuses, attendance bonuses, commissions, shift differentials, contest
   awards, and most "bonuses" a reasonable employee would expect as a matter
   of course are non-discretionary under §207(e)(3) and 29 C.F.R. §778.211.
   Divide the bonus by the total hours worked in the bonus period to get
   the per-hour increase to the regular rate. True discretionary bonuses
   (§207(e)(3)) require both the fact of payment AND the amount to be
   within the employer's sole discretion, determined at or near the end of
   the period — narrow category.
2. **The unpaid OT premium is 0.5×, not 1.5× — when straight time was
   already paid for all hours.** If the employee was paid straight time for
   every hour (including the OT hours) but no premium, they are owed the
   **half-time premium** on OT hours, not time-and-a-half: `unpaid OT =
   0.5 × regular rate × OT hours`. 29 C.F.R. §778.110(b). If the employee
   was NOT paid for the OT hours at all, the owed amount is 1.5× the
   regular rate on those hours. **State which pay posture you're assuming
   before you compute** — it determines 0.5× vs. 1.5× and is the most
   common error in this computation.
3. **Show your math.** Print the formula and the inputs explicitly:
   ```
   Regular rate    = (straight-time wages + non-discretionary bonuses + other non-excluded comp) ÷ total hours worked
   OT premium owed = 0.5 × regular rate × OT hours    [if straight time already paid for OT hours]
                   = 1.5 × regular rate × OT hours    [if OT hours were unpaid]
   ```
   A number without the formula is not usable by a wage-and-hour lawyer.
4. **Liquidated damages double the back-pay.** 29 U.S.C. §216(b). Liquidated
   damages equal the unpaid back-pay amount unless the employer proves, to
   the court's satisfaction, that the violation was in good faith and based
   on reasonable grounds to believe it was not a violation. 29 U.S.C.
   §260. Default assumption is liquidated damages apply; the employer bears
   the burden to avoid them.
5. **Statute of limitations is 2 years; 3 for willful violations.** 29 U.S.C.
   §255(a). State the lookback explicitly and compute both the 2-year and
   3-year figures unless the user has already established the willfulness
   posture.
6. **State overlay.** Many states have longer lookback, higher overtime
   multipliers (daily OT, double-time), and different regular-rate rules.
   Check state wage-and-hour law against the jurisdiction gate from Step 1
   and flag where state law compounds (higher cap) or replaces (different
   rate) federal. California, New York, Massachusetts, and Washington are
   the most frequent overlay hits.
7. **Attach the verify tag to the number.** Any back-pay amount produced by
   this skill carries `[verify — consult wage-and-hour counsel before
   asserting or paying]` on the line where the number appears. The computation is
   specialist work; the skill is scaffolding, not opinion.
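
The federal arithmetic in the scaffold above can be sketched end to end. All names and figures are hypothetical. The sketch assumes a single hourly rate, a 40-hour weekly threshold, a bonus already allocated to its workweek, and a lookback measured from the filing date against each payday. It does not model the state overlay.

```python
from dataclasses import dataclass
from datetime import date
from decimal import Decimal, ROUND_HALF_UP

VERIFY = "[verify \u2014 consult wage-and-hour counsel before asserting or paying]"
THRESHOLD = Decimal(40)  # assumption: weekly OT only, no daily OT


@dataclass(frozen=True)
class Week:
    payday: date
    hours: Decimal
    hourly: Decimal
    bonus: Decimal           # assumption: allocated to this week
    ot_straight_paid: bool   # pay posture: was straight time paid on OT hours?


def ot_owed(week):
    """Unpaid overtime for one workweek."""
    ot_hours = max(week.hours - THRESHOLD, Decimal(0))
    # Use straight time due for all hours, even hours that went unpaid.
    rate = (week.hourly * week.hours + week.bonus) / week.hours
    # 0.5x if straight time was already paid for OT hours, 1.5x if they were unpaid.
    multiplier = Decimal("0.5") if week.ot_straight_paid else Decimal("1.5")
    return multiplier * rate * ot_hours


def years_before(day, years):
    """Same calendar day N years earlier; Feb 29 falls back to Feb 28."""
    try:
        return day.replace(year=day.year - years)
    except ValueError:
        return day.replace(year=day.year - years, day=28)


def back_pay(weeks, filed, years):
    """Total owed for paydays inside the lookback window, rounded to cents."""
    cutoff = years_before(filed, years)
    total = sum((ot_owed(w) for w in weeks if cutoff <= w.payday <= filed),
                Decimal(0))
    return total.quantize(Decimal("0.01"), rounding=ROUND_HALF_UP)


def report(weeks, filed):
    """Both lookbacks, each line carrying the verify tag."""
    lines = []
    for years in (2, 3):
        base = back_pay(weeks, filed, years)
        # Default assumption: liquidated damages equal the back-pay.
        lines.append(f"{years}-year: back-pay ${base}; "
                     f"with liquidated damages ${2 * base} {VERIFY}")
    return lines


weeks = [
    Week(date(2022, 9, 2), Decimal(46), Decimal(12), Decimal(46), False),
    Week(date(2024, 3, 1), Decimal(46), Decimal(12), Decimal(46), True),
]
summary = report(weeks, date(2025, 6, 1))
```

Both sample weeks have a $13 regular rate and 6 OT hours. The paid week owes 0.5 × 13 × 6 = $39. The unpaid week owes 1.5 × 13 × 6 = $117. The 2-year window captures only the $39 week, while the 3-year window totals $156 before liquidated damages.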

If the question is a back-pay calculation and any of these inputs is
missing (bonus breakdown, whether straight time was paid for OT hours,
willfulness posture, state jurisdiction), **ask before computing**. If the
user cannot settle willfulness, compute both lookbacks per item 5. A
confident wrong number is the worst output this skill can produce.
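
A minimal sketch of that check, assuming hypothetical field names and question wording, and assuming `None` marks an input the user has not supplied.

```python
# Hypothetical keys and prompts for the four required inputs.
REQUIRED = {
    "bonus_breakdown": "What bonuses or other pay were received, and when?",
    "ot_straight_paid": "Was straight time paid for the OT hours?",
    "willfulness": "Is willfulness established, ruled out, or undetermined?",
    "state": "Which state does the employee work in?",
}


def questions_to_ask(facts):
    """Return a prompt for each input that is still unanswered."""
    # Test for None, not falsiness: False and [] are real answers.
    return [ask for key, ask in REQUIRED.items() if facts.get(key) is None]


facts = {"bonus_breakdown": [], "ot_straight_paid": False, "state": "State A"}
print(questions_to_ask(facts))
# ['Is willfulness established, ruled out, or undetermined?']
```

Computation would start only once the list comes back empty.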

### Step 3: The flag

Is this a close call? Be honest.

- If the answer is clear on the researched rule: say so. "Exempt — meets
  each element of the applicable duties test and the current salary
  threshold."
- If it's close: say so. "The duties test is borderline — this role could
  go either way. Recommend classifying as non-exempt to be safe, or getting
  a formal opinion."
- If the law is in flux: say so. "This rule has been amended recently — the
  current version takes effect [date]. Confirm effective date before relying
  on this answer."
- If you could not verify currency: say so. Do not guess.
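
The four outcomes above can be sketched as a selector. The function name and message wording are hypothetical, and it assumes the cautionary flags can stack while "clear" appears only when none of them applies.

```python
def build_flags(currency_verified, close_call=False, takes_effect=None):
    """Hypothetical helper: collect the Step 3 flags for one answer."""
    flags = []
    if not currency_verified:
        flags.append("Could not verify that this rule is current.")
    if close_call:
        flags.append("Close call: this could go either way.")
    if takes_effect is not None:
        # A pending or recent effective date marks the law as in flux.
        flags.append(f"Recently amended: current version takes effect {takes_effect}.")
    # Assumption: "clear" is reported only when no caution was raised.
    return flags or ["Clear on the researched rule."]


print(build_flags(currency_verified=True))  # ['Clear on the researched rule.']
```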

## Output format

Conversational. This is a Q&A, not a memo.

> **Research-connector pre-flight.** Before emitting the answer, check whether a legal research connector is reachable for this session — Westlaw, CourtListener, or any firm-configured research MCP. Collect this into the reviewer note per CLAUDE.md `## Outputs`: if no connector returns results in Step 2 (or none is configured at run time), record it in the **Sources:** line of the reviewer note — e.g., `not connected — cites from training knowledge; pinpoint cites (volume/page/subsection) carry the highest fabrication risk, spot-check those first`. Per-citation `[model knowledge — verify]` tags remain inline. Do not emit a standalone banner above the output.
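
A rough sketch of how the pre-flight result could feed the **Sources:** line. The function name and input shape are hypothetical; the not-connected wording comes from the note above.

```python
NOT_CONNECTED = (
    "not connected \u2014 cites from training knowledge; pinpoint cites "
    "(volume/page/subsection) carry the highest fabrication risk, "
    "spot-check those first"
)


def sources_line(result_counts):
    """Hypothetical helper: result_counts maps connector name to hit count."""
    # An empty mapping (nothing configured) and all-zero counts read the same.
    if any(hits > 0 for hits in result_counts.values()):
        return None
    return f"**Sources:** {NOT_CONNECTED}"


print(sources_line({"Westlaw": 0, "CourtListener": 0}))  # **Sources:** not connected ...
```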

> **Jurisdiction assumption.** Answers apply only to the jurisdiction identified. Wage-hour rules, exemption thresholds, and final-pay timing vary materially by state and country, and many rules index or change year over year. If the employee works in another jurisdiction, or the question is answered for the default-footprint state, this answer may not apply as written.

```
**[Jurisdiction]:** [The researched rule, one paragraph, with pinpoint cite
and currency note.]

[If close call or shifting law: the flag.]

[If the answer differs in other footprint jurisdictions: one line noting that,
and whether the differences are material.]
```
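
The template's two conditional paragraphs can be sketched as optional parts. `render_answer`, its parameters, and the sample text are hypothetical placeholders, not statements of any rule.

```python
def render_answer(jurisdiction, rule, flag=None, footprint_note=None):
    """Hypothetical helper: fill the template, dropping parts that don't apply."""
    parts = [f"**{jurisdiction}:** {rule}"]
    # Include the flag and the cross-jurisdiction line only when present.
    parts += [part for part in (flag, footprint_note) if part]
    return "\n\n".join(parts)


print(render_answer("State A", "Placeholder rule text.", flag="Close call."))
```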

> **Verify citations.** Any case, statute, regulation, or wage-order cite above was generated with AI assistance. Before relying on a cite, check it against Westlaw, CourtListener, the relevant state agency's site, or your firm's research tool for accuracy, currency, and subsequent history. Fabricated or misquoted citations in filings or formal advice have resulted in sanctions.

## Close with the next-steps decision tree

End with the next-steps decision tree per CLAUDE.md `## Outputs`. Customize the options to what this skill just produced — the five default branches (draft the X, escalate, get more facts, watch and wait, something else) are a starting point, not a lock-in. The tree is the output; the lawyer picks.

## What this skill does not do

- State the rule from memory — every answer is grounded in a researched,
  cited primary source verified for currency.
- Make classification decisions for borderline cases. It states the rule and
  flags the close call; a human decides.
- Give a 50-state survey unless asked. It answers for the relevant
  jurisdiction(s).
- Track when the answer changes. If thresholds index or the law shifts, the
  answer goes stale. Re-ask to get the current rule.
