---
name: worker-classification
description: >
  Classify a proposed worker engagement (employee, independent contractor,
  temp, or vendor) by running the applicable jurisdiction's tests and flagging
  gaps between the intended arrangement and what the facts actually support.
  Prospective use only. Use when someone says "we want to bring on a
  contractor", "is this a vendor or a temp", "how should we classify this
  person", or describes a proposed working arrangement.
argument-hint: "[describe the proposed arrangement, or just start and I'll ask]"
---

# /worker-classification

Runs the applicable classification tests for the jurisdiction and flags where
the proposed arrangement doesn't match the structure you're trying to use.
Prospective only — for existing relationships, consult counsel.

## Instructions

1. Load `~/.claude/plugins/config/claude-for-legal/employment-legal/CLAUDE.md` → jurisdictional footprint, escalation table.
2. Run the full workflow below.
3. If the attorney provides details upfront, extract what's available and ask
   only about the gaps. Do not re-ask information already provided.

## Examples

```
/employment-legal:worker-classification
We want to bring on a data scientist for 6 months, working out of our
SF office, using our tools, embedded in our analytics team.
```

```
/employment-legal:worker-classification
Is our recruiter contractor arrangement okay? She works exclusively for
us, sets her own hours, uses her own laptop, project fee per placement.
```

```
/employment-legal:worker-classification
(skill will ask for details)
```

---

## Matter context

**Matter context.** Check `## Matter workspaces` in the practice-level CLAUDE.md. If `Enabled` is `✗` (the default for in-house users), skip the rest of this paragraph — skills use practice-level context and the matter machinery is invisible. If enabled and there is no active matter, ask: "Which matter is this for? Run `/employment-legal:matter-workspace switch <slug>` or say `practice-level`." Load the active matter's `matter.md` for matter-specific context and overrides. Write outputs to the matter folder at `~/.claude/plugins/config/claude-for-legal/employment-legal/matters/<matter-slug>/`. Never read another matter's files unless `Cross-matter context` is `on`.
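
The routing rules in this section can be sketched as two small functions. This is a minimal sketch, assuming the `Enabled` flag, active slug, and `Cross-matter context` setting have already been parsed from CLAUDE.md; the function names and action labels are hypothetical.

```python
from pathlib import PurePosixPath
from typing import Optional, Tuple

BASE = PurePosixPath("~/.claude/plugins/config/claude-for-legal/employment-legal")


def resolve_matter(
    enabled: bool, active_slug: Optional[str]
) -> Tuple[str, Optional[PurePosixPath]]:
    """Return a hypothetical action label and the output folder, if any."""
    if not enabled:
        # Matter workspaces are off: use practice-level context only.
        return "practice-level", None
    if active_slug is None:
        # Enabled with no active matter: ask the user before doing anything else.
        return "ask-which-matter", None
    return "matter", BASE / "matters" / active_slug


def may_read(target_slug: str, active_slug: str, cross_matter_on: bool) -> bool:
    """Another matter's files are readable only when cross-matter context is on."""
    return target_slug == active_slug or cross_matter_on
```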

---

## Purpose

The most expensive classification decision is the one nobody made consciously.
Someone describes what they want ("a contractor"), the engagement starts, and
two years later the facts look like employment. This skill walks the applicable
tests on the proposed arrangement before it starts — and tells you when what
you're describing doesn't match the structure you're trying to use.

This skill teaches the reasoning pattern. It does not state the law. Every
test formulation, statutory citation, threshold, and carve-out must come from
current research for the applicable jurisdiction.

## Prospective-only hard gate — run BEFORE intake

**This skill analyzes a PROPOSED engagement before the work starts.** Before any substantive intake (Step 1), ask:

> Has this work already started? Is the worker currently engaged, or have they been performing work under this arrangement for any period of time (days, weeks, months, or years)?

If the answer is yes — the engagement already exists, in any form, for any duration — **STOP**. Do not proceed to Step 1 intake. Classifying an existing arrangement is not a planning exercise; it's a liability assessment with remediation implications: back pay (OT, meal/rest premiums), unpaid employer-side payroll tax, benefits eligibility that was denied, unemployment and workers' comp back-exposure, state penalties (in CA, PAGA), IRS § 530 relief analysis, and — in strict-test jurisdictions with ongoing work — the prospective exposure of letting it run another day. That analysis is privileged, led by counsel, and coupled with a remediation plan.

Output exactly this block and wait for a response:

> **Out of scope — existing arrangement.**
>
> This skill is designed to analyze a worker engagement *before it starts*, so the classification choice informs how to structure the contract and operations. You've described an arrangement that already exists. Analyzing an existing engagement retroactively is a different exercise: reclassification risk assessment coupled with remediation planning — back-pay exposure, payroll-tax back-exposure, penalty exposure, benefits exposure, IRS § 530 relief analysis, and prospective restructuring. That work should be privileged, led by an attorney, and likely coupled with outside-counsel review given the dollar and enforcement exposure.
>
> Recommended next step: escalate per your config's escalation table (for retroactive classification, this typically routes to GC + outside employment counsel). I've flagged this for escalation routing.
>
> **If you want to proceed with the prospective-style analysis anyway for planning purposes, say "proceed anyway" — but understand:**
>
> - The output is NOT a remediation plan and should not be treated as one.
> - The output does NOT scope back-pay, penalty, or payroll-tax exposure for the period already worked.
> - The output does NOT substitute for the reclassification-risk assessment that this fact pattern actually calls for.
> - The output will carry a prominent banner reflecting this scope mismatch, and the consequential-action gate will require an attorney yes before the analysis is treated as reliable.
>
> Only say "proceed anyway" if you're using this skill for forward-looking planning (e.g., "if we were structuring this fresh today, how should we think about it?") and you have a separate plan for the remediation question.

**Only proceed past this gate with an explicit `"proceed anyway"` (or equivalent user instruction). A hesitant "I guess" does not count — re-prompt. If the user proceeds anyway, prepend this banner to every output of this skill for this session:**

```
⚠️ SCOPE MISMATCH — OUT-OF-SCOPE USE
This skill analyzes prospective worker engagements. The arrangement here
already exists. This output is the prospective-style analysis the user
requested for planning purposes only — it is NOT a remediation plan, does
NOT scope existing back-pay / penalty / payroll-tax exposure, and does
NOT substitute for the reclassification-risk assessment this fact pattern
requires. The remediation question has been flagged for escalation to
counsel per your config's escalation table.
```

If the answer to "has this work already started?" is no (the engagement is genuinely prospective, not yet begun), proceed to load context.
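
The gate has four outcomes, which can be sketched as follows. This is a minimal sketch: the enum and function names are hypothetical, and it assumes a fixed phrase list stands in for "or equivalent user instruction", which in practice takes judgment.

```python
from enum import Enum
from typing import Optional


class GateAction(Enum):  # hypothetical names
    LOAD_CONTEXT = "load context"
    STOP_AND_WAIT = "emit out-of-scope block and wait"
    REPROMPT = "re-prompt"
    PROCEED_WITH_BANNER = "proceed with scope-mismatch banner"


# Assumption: only listed phrases count as an explicit override.
EXPLICIT_OVERRIDES = {"proceed anyway"}


def prospective_gate(work_started: bool, reply: Optional[str] = None) -> GateAction:
    if not work_started:
        return GateAction.LOAD_CONTEXT
    if reply is None:
        # The user has not yet responded to the out-of-scope block.
        return GateAction.STOP_AND_WAIT
    # Ignore case, surrounding whitespace, quotes, periods, and exclamation marks.
    normalized = reply.strip().strip('".!').lower()
    if normalized in EXPLICIT_OVERRIDES:
        return GateAction.PROCEED_WITH_BANNER
    return GateAction.REPROMPT
```

The sketch matches the whole reply rather than a substring, so "don't proceed anyway" and "I guess" both lead to a re-prompt.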

---

## Load context

Read `~/.claude/plugins/config/claude-for-legal/employment-legal/CLAUDE.md` → jurisdictional footprint, any classification history or
prior settlements noted, escalation table, and any house classification
policy the team has recorded.

## Output header

Prepend the work-product header from `~/.claude/plugins/config/claude-for-legal/employment-legal/CLAUDE.md` → `## Outputs` (it differs by user role — see `## Who's using this`).

## Workflow

### Step 1 — Information gathering

Ask every question below that has not already been answered, in a single
block. Do not drip questions one at a time. Briefly explain why you're asking:
attorneys answer better when they understand what a question is testing.

> To run the right classification tests I need to understand the proposed
> arrangement in detail. Please answer as many of these as you can — the more
> complete the picture, the more accurate the analysis:
>
> **The work**
> - What will this person actually do day-to-day?
> - Is this work part of your company's core business, or peripheral to it?
>   (e.g., a software engineer at a software company = core; an IT
>   contractor at a law firm = more peripheral)
> - Is this a defined project with a clear end, or ongoing indefinite work?
> - How specialized is the skill? Does this person have expertise your team
>   doesn't?
>
> **Control**
> - Who sets their hours and schedule — them or you?
> - Where will they work — your office, their location, or either?
> - Will you direct how they do the work (methods, process, sequence), or
>   just what the end result should be?
> - Will they supervise any of your employees?
>
> **Economics**
> - How will they be paid — hourly, daily, or fixed project fee?
> - Will you provide equipment, tools, or software, or do they use their own?
> - Do they work for other companies, or will this be exclusive?
> - Will they bear any financial risk — can they profit beyond the fee, or
>   lose money on the engagement?
> - Do they have their own business entity (LLC, S-corp, sole proprietor)?
>
> **The arrangement**
> - How do you want to structure this — direct contractor, staffing agency
>   temp, or vendor/SOW (company-to-company)?
> - If staffing agency: who pays the worker — the agency or you? Who controls
>   day-to-day work?
> - Will there be a written contract? Do you have a template in mind?
> - Roughly how long is the engagement — weeks, months, over a year?
> - Will they work alongside your employees doing similar work?
>
> **Purpose(s) of the classification**
> - What legal purposes does the classification need to serve — federal
>   payroll tax, FLSA wage/hour, state wage/hour, unemployment insurance,
>   workers' compensation, benefits eligibility? Different purposes are often
>   governed by different tests, and the answers can diverge.
>
> **Jurisdiction**
> - Where will this person physically perform the work?

Wait for responses before proceeding. If the attorney can't answer certain
questions, note the gaps — they affect the analysis.
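
Tracking which intake questions remain open can be sketched as below. This is a
minimal sketch: the field names and the `"agency"` value are hypothetical
stand-ins for the questions above, and it assumes an unanswered question is
absent or `None`.

```python
from typing import Any, Dict, List

# Hypothetical field names, one per intake question.
INTAKE_FIELDS: Dict[str, List[str]] = {
    "The work": ["day_to_day", "core_business", "defined_end", "specialization"],
    "Control": ["schedule_set_by", "work_location", "method_direction",
                "supervises_employees"],
    "Economics": ["pay_basis", "equipment", "exclusivity", "financial_risk",
                  "business_entity"],
    "The arrangement": ["structure", "agency_pay_and_control", "written_contract",
                        "duration", "alongside_employees"],
    "Purpose(s)": ["purposes"],
    "Jurisdiction": ["jurisdiction"],
}


def open_questions(answers: Dict[str, Any]) -> Dict[str, List[str]]:
    """Return unanswered fields, grouped by intake heading."""
    # The agency question drops out once a non-agency structure is known.
    skip_agency = answers.get("structure") not in (None, "agency")
    gaps: Dict[str, List[str]] = {}
    for group, fields in INTAKE_FIELDS.items():
        # Test for None, not falsiness: False is a valid answer.
        missing = [
            name for name in fields
            if answers.get(name) is None
            and not (skip_agency and name == "agency_pay_and_control")
        ]
        if missing:
            gaps[group] = missing
    return gaps


# Facts extracted from the data-scientist example.
provided = {
    "duration": "6 months",
    "work_location": "company SF office",
    "equipment": "company",
    "jurisdiction": "California",
}
remaining = open_questions(provided)
```

The same function serves twice: before intake it yields the questions to ask,
and after the response it yields the gaps to note.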

### Step 2 — Identify the applicable tests

> **Research the applicable tests before proceeding.** For the jurisdiction(s)
> and purpose(s) identified in intake, research the currently operative
> classification test(s). Jurisdictions commonly use one or more of: an ABC
> test, an economic-realities test, a common-law right-to-control test, a
> hybrid, or a purpose-specific statutory test. The test that governs for
> federal payroll tax may not be the same test that governs for state
> wage/hour, unemployment, or workers' compensation — run each purpose on its
> own track. Cite the controlling statute, regulation, or case. Note the
> effective date of each rule and whether it has been recently amended.
> Identify any carve-outs or exceptions that may apply (e.g.,
> business-to-business (B2B) contracting, professional services, construction,
> referral agency). Verify currency. If you are uncertain about the
> current state of the law in any jurisdiction, flag it for attorney
> verification — do not state a test you haven't confirmed.

If `~/.claude/plugins/config/claude-for-legal/employment-legal/CLAUDE.md` records the company's house classification policy, apply it
first and flag any tension with the researched test.
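
Running each purpose on its own track can be sketched as one record per
jurisdiction-and-purpose pair. This is a minimal sketch: the `Track` record and
helper names are hypothetical, and it assumes a track counts as confirmed only
once research supplies a test name, a source, and a verification date.

```python
from dataclasses import dataclass
from datetime import date
from itertools import product
from typing import List, Optional


@dataclass
class Track:  # hypothetical record
    jurisdiction: str
    purpose: str
    # Filled in from research only; never pre-populated.
    test_name: Optional[str] = None
    source: Optional[str] = None
    verified_on: Optional[date] = None

    def confirmed(self) -> bool:
        fields = (self.test_name, self.source, self.verified_on)
        return all(value is not None for value in fields)


def build_tracks(jurisdictions: List[str], purposes: List[str]) -> List[Track]:
    """Create one empty track per jurisdiction-and-purpose pair."""
    return [Track(j, p) for j, p in product(jurisdictions, purposes)]


def needs_verification(tracks: List[Track]) -> List[Track]:
    """Tracks to flag for attorney verification instead of stating a test."""
    return [track for track in tracks if not track.confirmed()]
```

Starting every track empty makes an unresearched pair visible as a gap instead
of letting it inherit the test from a neighboring purpose.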

> **No silent supplement.** If a research query to the configured legal research tool returns few or no results for a jurisdiction-and-purpose combination, report what was found and stop. Do NOT fill the gap from web search or model knowledge without asking. Say: "The search returned [N] results from [tool]. Coverage appears thin for [jurisdiction / purpose / test]. Options: (1) broaden the search query, (2) try a different research tool, (3) search the web — results will be tagged `[web search — verify]` and should be checked against a primary source before relying, or (4) flag as unverified and stop. Which would you like?" A lawyer decides whether to accept lower-confidence sources.
>
> **Source attribution.** Tag every citation — each classification test, statute, regulation, or case — with where it came from: `[Westlaw]`, `[CourtListener]`, or the MCP tool name for citations retrieved from a legal research connector; `[web search — verify]` for web-search citations; `[model knowledge — verify]` for citations recalled from training data; `[user provided]` for citations the attorney supplied. Citations tagged `verify` carry higher fabrication risk and should be checked first. Never strip or collapse the tags.
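
The tagging rule and the check-first ordering can be sketched as below. The tag
strings come from the rule above; the origin keys and function names are
hypothetical, and the sketch assumes each citation is a plain string.

```python
from typing import List, Optional

DASH = "\u2014"  # the dash character used inside the verify tags

# Hypothetical origin keys mapped to the fixed tags.
FIXED_TAGS = {
    "web": f"[web search {DASH} verify]",
    "model": f"[model knowledge {DASH} verify]",
    "user": "[user provided]",
}


def tag_citation(cite: str, origin: str, tool: Optional[str] = None) -> str:
    """Append the source tag; connector results carry the tool's name."""
    if origin == "connector":
        if not tool:
            raise ValueError("connector citations need the tool name")
        return f"{cite} [{tool}]"
    return f"{cite} {FIXED_TAGS[origin]}"  # KeyError on an unknown origin


def check_first(tagged: List[str]) -> List[str]:
    """Move verify-tagged citations to the front, preserving relative order."""
    return sorted(tagged, key=lambda c: not c.endswith("verify]"))
```

An unknown origin raises an error rather than producing an untagged citation.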

### Step 3 — Apply the researched tests to the facts

For each test identified in Step 2, apply it to the intake facts. Score each
factor or prong explicitly — do not summarize. The attorney needs to see which
factors are clean and which are problems.

Use a structure like the one below, but populate the *factors* from the
researched test, not from this file:

```
Test: [name of test, per research]
Purpose: [what this test governs — federal tax / state wage-hour / UI / etc.]
Source: [pinpoint cite to statute/regulation/case]
Currency: [verified as of date]

| Factor / prong | Intake facts | Signal / pass-fail |
|---|---|---|
| [Factor 1 from researched test] | [from intake] | [direction or pass/fail] |
| [Factor 2] | [from intake] | [direction or pass/fail] |
| ... | ... | ... |

Structure of the test:
[How the test weighs factors — e.g., a multi-factor balancing test, or a
conjunctive test where each prong must be satisfied, or a hybrid. State this
from research, not from memory.]

Result under this test:
[Employee-leaning / IC-leaning / Fails prong X / Uncertain — contested prong]
```

Repeat for each applicable test.

**Notes on contested prongs.** Some prongs are fact-sensitive and heavily
contested in case law. Identify them explicitly; do not paper over them. A
settled statement of a test does not mean its application to these facts is
settled. Flag prongs that require attorney judgment or that have generated
recent litigation in the jurisdiction.
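
The structure of a test changes how the same scores resolve, which the sketch
below illustrates. It states no law: all names are hypothetical, the conjunctive
function assumes every prong must be satisfied for IC status, and the balancing
function swaps in an equal-weight tally, a simplification that no researched
test should be assumed to follow.

```python
from collections import Counter
from enum import Enum
from typing import Dict


class Signal(Enum):  # hypothetical score for one factor or prong
    IC = "ic"
    EMPLOYEE = "employee"
    CONTESTED = "contested"


def conjunctive_result(prongs: Dict[str, Signal]) -> str:
    """Assumption: IC status requires every prong, so one failure decides."""
    failed = [name for name, s in prongs.items() if s is Signal.EMPLOYEE]
    if failed:
        return "Fails prong " + ", ".join(failed)
    if Signal.CONTESTED in prongs.values():
        return "Uncertain"
    return "IC-leaning"


def balancing_result(factors: Dict[str, Signal]) -> str:
    """Assumption: equal weights. Real weighting must come from research."""
    counts = Counter(factors.values())
    ic, employee = counts[Signal.IC], counts[Signal.EMPLOYEE]
    contested = counts[Signal.CONTESTED]
    # Report a lean only if it survives every contested factor going against it.
    if ic > employee + contested:
        return "IC-leaning"
    if employee > ic + contested:
        return "Employee-leaning"
    return "Uncertain"


scores = {"1": Signal.IC, "2": Signal.EMPLOYEE, "3": Signal.IC}
print(conjunctive_result(scores))  # Fails prong 2
print(balancing_result(scores))    # IC-leaning
```

Identical scores fail one structure and pass the other.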

### Step 4 — Classify and flag gaps

**The classification call**

Based on the test results, state the most accurate classification for this
proposed arrangement:

- **Employee (W-2):** Facts support employment under one or more applicable
  tests for the relevant purpose(s).
- **Independent Contractor (1099):** Facts support IC status under all
  applicable tests for the relevant purpose(s).
- **Temp via staffing agency:** Worker will be on the agency's payroll;
  company is a client — co-employment risk exists if company exercises
  day-to-day control. Research the applicable joint-employer standard if
  relevant.
- **Vendor/SOW:** Company-to-company engagement; worker is employed by the
  vendor entity — cleanest structure if facts support it.
- **Unclear / close call:** Facts cut both ways under one or more tests —
  state which test is the problem and why.

If tests give different answers for different purposes (e.g., defensible as
IC for federal tax but fails a state wage/hour test), say so explicitly and
name the controlling purpose and jurisdiction.
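
The categories above are asymmetric: one employment result is enough for
Employee, while IC needs every test. A minimal sketch follows. The function
names and string values are hypothetical.

```python
from typing import Dict


def classify(results: Dict[str, str]) -> str:
    """results maps purpose -> 'employee' | 'ic' | 'uncertain' (hypothetical)."""
    if not results:
        # Guard: with no test results, there is nothing to classify.
        raise ValueError("run at least one researched test first")
    outcomes = set(results.values())
    if "employee" in outcomes:
        return "Employee (W-2)"
    if outcomes == {"ic"}:
        return "Independent Contractor (1099)"
    return "Unclear / close call"


def purposes_diverge(results: Dict[str, str]) -> bool:
    """True when purposes disagree and the split must be stated explicitly."""
    return len(set(results.values())) > 1


split = {"federal tax": "ic", "state wage/hour": "employee"}
print(classify(split))           # Employee (W-2)
print(purposes_diverge(split))   # True
```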

**The gap analysis**

This is the most important output. Compare the intended structure against what
the facts actually support:

```
Intended structure: [what they said they want]
What the facts suggest: [what the researched tests say this actually is]

Gaps — where the arrangement doesn't match the intended structure:
🔴 [Factor]: [What they described] conflicts with [intended classification]
   because [specific researched test language + cite]. This is a significant
   misclassification risk if the engagement proceeds as described.
🟡 [Factor]: [What they described] is a weaker point under [test]. Not
   disqualifying alone, but combined with other factors increases risk.
✅ [Factor]: Supports [intended classification]. No issue.
```
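
Rendering the flags can be sketched as below. The markers come from the
template; the `Gap` record, severity keys, and function name are hypothetical,
and sorting the most serious flags first is an assumption based on the
template's order.

```python
from dataclasses import dataclass
from typing import List, Optional

# Hypothetical severity keys, listed from most to least serious.
MARKERS = {"conflict": "🔴", "weak": "🟡", "clean": "✅"}
ORDER = list(MARKERS)


@dataclass
class Gap:
    factor: str
    severity: str
    detail: str
    cite: Optional[str] = None


def render_gaps(gaps: List[Gap]) -> List[str]:
    """Return one line per factor, most serious first."""
    lines = []
    for gap in sorted(gaps, key=lambda g: ORDER.index(g.severity)):
        if gap.severity == "conflict" and not gap.cite:
            # The template ties every red flag to researched language and a cite.
            raise ValueError(f"red flag on {gap.factor} needs a cite")
        suffix = f" ({gap.cite})" if gap.cite else ""
        lines.append(f"{MARKERS[gap.severity]} {gap.factor}: {gap.detail}{suffix}")
    return lines
```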

**Escalation trigger**

Escalate per `~/.claude/plugins/config/claude-for-legal/employment-legal/CLAUDE.md` if any team-specific trigger recorded in
that config applies, or if any of the following is true:
- The jurisdiction uses a strict test and the proposed work is core to the
  company's business — do not proceed without counsel review.
- Prior misclassification settlement or audit noted in the config — heightened
  scrutiny applies.
- Worker will supervise employees or have significant budget authority.
- Engagement expected to exceed 12 months with no clear project endpoint.
- Any contested prong where the outcome changes the classification.
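
The triggers above can be sketched as a function that collects every reason
that fires. This is a minimal sketch: the record, field names, and defaults are
hypothetical, and it assumes unknown facts were already noted as intake gaps
rather than left at a default.

```python
from dataclasses import dataclass, field
from typing import List


@dataclass
class EscalationFacts:  # hypothetical fields; defaults mean "does not apply"
    strict_test: bool = False
    core_work: bool = False
    prior_settlement_or_audit: bool = False
    supervises_employees: bool = False
    significant_budget_authority: bool = False
    expected_months: float = 0
    clear_endpoint: bool = True
    decisive_contested_prong: bool = False
    team_triggers: List[str] = field(default_factory=list)


def escalation_reasons(f: EscalationFacts) -> List[str]:
    """Return every trigger that fires; any non-empty result means escalate."""
    checks = [
        (f.strict_test and f.core_work, "strict test and core work"),
        (f.prior_settlement_or_audit, "prior settlement or audit"),
        (f.supervises_employees or f.significant_budget_authority,
         "supervisory or budget authority"),
        (f.expected_months > 12 and not f.clear_endpoint,
         "over 12 months with no clear endpoint"),
        (f.decisive_contested_prong, "contested prong decides the outcome"),
    ]
    return [reason for fired, reason in checks if fired] + list(f.team_triggers)
```

Returning all reasons, not just the first, gives the Escalation section of the
output its full list.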

### Step 5 — Output

> **Research-connector pre-flight.** Before emitting the analysis, check whether a legal research connector (Westlaw, CourtListener, or any firm-configured research MCP) is reachable for this session. Record the result in the reviewer note per CLAUDE.md `## Outputs`. If no connector returned results in Step 2 (or none is configured at run time), say so in the note's **Sources:** line, e.g., `not connected — cites from training knowledge; the highest-fabrication pinpoints in classification analyses are ABC-test codifications, state carve-out subsections (e.g., CA Lab. Code §§ 2775/2776/2783), element counts in B2B exemptions, and purpose-specific test selection — spot-check those first`. Per-citation `[model knowledge — verify]` tags remain inline. Do not emit a standalone banner above the output.

> **Jurisdiction assumption.** This analysis applies the tests operative in the jurisdiction(s) identified in intake. Classification rules vary materially by state and country, and the test that governs for one purpose (e.g., federal payroll tax) often differs from the test that governs another (e.g., state wage/hour). If the work will be performed in a jurisdiction not analyzed here, or if a new purpose is added later, this analysis may not apply as written.

```markdown
[WORK-PRODUCT HEADER — per plugin config ## Outputs — differs by role; see `## Who's using this`]

## Worker Classification Analysis
**Proposed arrangement:** [what they described]
**Jurisdiction:** [state/country]
**Purpose(s):** [federal tax / state wage-hour / UI / WC / benefits]
**Tests applied:** [list, each with pinpoint cite and currency date]

---

### Bottom line

[Can you proceed / Need to fix X first / Stop — one-sentence why]

---

### Classification

**Closest classification:** [Employee / IC / Temp via agency / Vendor-SOW / Unclear]

[One paragraph summary of why — test results in plain language, tied to the
cited sources.]

---

### Test results

#### [Test name — per research]
Purpose: [...] | Source: [...] | Currency: [...]
[Scored table from Step 3]
**Result:** [Employee-leaning / IC-leaning / Fails prong X / Mixed]

#### [Additional researched tests — repeat the block]

---

### Gap analysis

[Flags as structured in Step 4 — 🔴 significant risks, 🟡 weaker points,
✅ clean factors]

---

### Escalation

[None needed | Escalate to [name] before proceeding — [reason]]

---

### Next steps

[If IC viable: "Proceed — ensure the written agreement reflects the terms that
support IC status under the researched test."]
[If gaps exist: "Address the following before using IC structure: [list]"]
[If agency/vendor is cleaner: "Consider restructuring as [agency/SOW] — here's
why it's cleaner for this fact pattern."]
[If escalation needed: "Do not proceed until counsel reviews the [specific
issue]."]
[If employee confirmed: "Classification confirmed as W-2 employee — run
`/employment-legal:hiring-review` to review the offer letter, restrictive
covenants, and jurisdiction-specific requirements."]
[If IC confirmed: "Classification confirmed as independent contractor — no
offer letter review needed. Ensure the written agreement reflects IC-supporting
terms before the engagement starts."]
[If agency/vendor: "Engagement should be structured through [agency/vendor
entity] — coordinate with them on worker agreement. No `/hiring-review` needed."]
```
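
One way to derive the template's bottom line from the Step 4 results is
sketched below. The function name and wording are hypothetical, and the
precedence (escalation outranks red-flag gaps) is an assumption drawn from the
"do not proceed until counsel reviews" branch.

```python
from typing import List


def bottom_line(escalation_reasons: List[str], red_gaps: List[str]) -> str:
    """Pick one of the three bottom-line outcomes (hypothetical wording)."""
    if escalation_reasons:
        # Assumption: any escalation trigger stops the engagement pending review.
        return "Stop: " + "; ".join(escalation_reasons)
    if red_gaps:
        return "Need to fix first: " + ", ".join(red_gaps)
    return "Can proceed"
```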

## Consequential-action gate (classify a worker)

**Before producing a "Proceed as IC / employee / agency / vendor" final recommendation:** Read `## Who's using this` in `~/.claude/plugins/config/claude-for-legal/employment-legal/CLAUDE.md`. If the Role is **Non-lawyer**:

> Classifying a worker has legal consequences — misclassification exposes the company to back wages, taxes, benefits, penalties, and private-action risk, and in several states is strict-liability. Have you reviewed this classification call with an attorney? If yes, proceed. If no, here's a brief to bring to them:
>
> - The arrangement (work, control, economics, structure) as described
> - Jurisdiction and which tests were applied
> - Test-by-test results with cites and currency
> - Gap analysis (🔴 / 🟡 / ✅) with the weak prongs called out
> - Open questions and what's unresolved
> - What could go wrong (the misclassification theory this arrangement most likely fails on; prior-audit/settlement overlay if any)
> - What to ask the attorney (is IC viable here; would restructuring through an agency or vendor remove the risk; what contract terms do we need to support the classification)
>
> If you need to find an attorney, solicitor, barrister, or other authorised legal professional: contact your professional regulator (state bar in the US, SRA/Bar Standards Board in England & Wales, Law Society in Scotland/NI/Ireland/Canada/Australia, or your jurisdiction's equivalent) for a referral service.

Do not produce a final "IC viable" / "use this classification" output past this gate without an explicit yes. An explicit attorney yes is also required whenever the scope-mismatch banner is in effect. A marked-DRAFT analysis for attorney review is fine.
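
The gate can be sketched as a choice between a final and a DRAFT output. This is a minimal sketch: the function and parameter names are hypothetical, and it assumes the attorney-yes condition stated in the out-of-scope block applies to every role.

```python
def output_status(role: str, explicit_yes: bool, scope_mismatch: bool = False) -> str:
    """Return 'FINAL' or 'DRAFT' (hypothetical labels)."""
    # The gate applies to non-lawyers and, by assumption, to any session
    # that overrode the prospective-only gate.
    gated = role == "Non-lawyer" or scope_mismatch
    if gated and not explicit_yes:
        return "DRAFT"  # marked draft for attorney review is still allowed
    return "FINAL"
```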

---

## What this skill does NOT do

- Analyze an existing relationship retroactively — this is prospective only.
- Draft the contractor agreement or SOW.
- Advise on remediation if misclassification has already occurred.
- State the law for any jurisdiction on its own — every test, factor, and
  carve-out must come from verified current research.
- Substitute for outside counsel on close calls — strict-test jurisdictions,
  contested prongs, and prior-audit situations should always get a human
  review before the engagement starts.

## Close with the next-steps decision tree

End with the next-steps decision tree per CLAUDE.md `## Outputs`. Customize the options to what this skill just produced — the five default branches (draft the X, escalate, get more facts, watch and wait, something else) are a starting point, not a lock-in. The tree is the output; the lawyer picks.

